---
title: Security posture in the Compliance API
url: https://platform.claude.com/docs/en/manage-claude/compliance-security-posture/overview
description: Understand what the Compliance API exposes about the Security posture page (Security Center) in claude.ai and where to start.
---

<Note>
  To enable the Compliance API, see [Set up the Compliance API](https://platform.claude.com/docs/en/manage-claude/compliance-api-access).
</Note>

The **Security posture** page in claude.ai **Organization settings** compares your organization’s Claude settings with Anthropic’s recommended security controls. The sidebar item is **Security posture**, and the page it opens is headed **Security Center**. Security posture reports on your settings and does not change them. Through the Compliance API, your security tools can read both the changes that the page records and the current results.

## Choose your path

To send the changes that the page records to your security information and event management (SIEM) system, start with [Send Security posture events to your SIEM](https://platform.claude.com/docs/en/manage-claude/compliance-security-posture/send-events). If you already ingest the whole Activity Feed, you already have these events; check the two items in the [If you already ingest the full feed](https://platform.claude.com/docs/en/manage-claude/compliance-security-posture/send-events#if-you-already-ingest-the-full-feed) section.

To work with the events, use these pages:

* To alert on risky changes, see [Detect changes in Security posture](https://platform.claude.com/docs/en/manage-claude/compliance-security-posture/detect-changes).
* To normalize to the Open Cybersecurity Schema Framework (OCSF), see [Map Security posture events to OCSF](https://platform.claude.com/docs/en/manage-claude/compliance-security-posture/ocsf-mapping).
* To find who accepted which risk, when, and until when, see [Security posture events reference](https://platform.claude.com/docs/en/manage-claude/compliance-security-posture/events-reference); for risks in effect, see [Current results](https://platform.claude.com/docs/en/manage-claude/compliance-security-posture/overview#current-results).

To work with current results from the Compliance API endpoint, use these pages:

* For dashboards, see [Security posture results reference](https://platform.claude.com/docs/en/manage-claude/compliance-security-posture/results-reference).
* To verify stored events, see [Check stored Security posture events against current results](https://platform.claude.com/docs/en/manage-claude/compliance-security-posture/check-events-against-results).
* If the endpoint and the page disagree, see [How an attestation shows in the response](https://platform.claude.com/docs/en/manage-claude/compliance-security-posture/results-reference#how-an-attestation-shows-in-the-response).

For help with the Security posture page itself, use these pages:

* To learn who can see the Security posture page, attest on it, or turn it off and on, see [Roles for the Security posture page](https://platform.claude.com/docs/en/manage-claude/compliance-security-posture/roles).
* If the Security posture page refuses to save an attestation because of its comment, see [Refused saves on the Security posture page](https://platform.claude.com/docs/en/manage-claude/compliance-security-posture/refused-saves).
* To learn how long Anthropic stores attestations and how they are encrypted, see [Attestation retention and encryption](https://platform.claude.com/docs/en/manage-claude/compliance-security-posture/attestation-retention).

To understand the data, read on.

## What Security posture evaluates

Security posture evaluates a list of controls and gives each one a result.

### Controls

A control is one recommended setting or practice, such as single sign-on. Each control has a display name and an identifier. The identifier is the same for every organization. A control can also have a current value (`current_value`) and a recommended value (`desired_state`). Controls come in three kinds:

| Kind | What decides its result | Example |
| ----- | ----- | ----- |
| Automatic control | An automatic check of the current value against the recommended value, unless an attestation is in effect. | `sso_enabled` |
| Manual control | A person, because Anthropic cannot read the setting, for example when it lives in another vendor’s console. | `oauth_conditional_access` |
| Information-only control | Nothing: there is no recommended value, so the control is reported and not rated. | `allowed_invite_domains` |
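The table can be sketched as a small local data model, for example inside a reporting tool. This is a minimal sketch: `current_value`, `desired_state`, and the two control identifiers come from this page, while `Kind`, its values, `Control`, and `decided_by` are hypothetical and are not part of the API.

```python
from dataclasses import dataclass
from enum import Enum
from typing import Any


class Kind(Enum):
    # Hypothetical labels for the three kinds of control.
    AUTOMATIC = "automatic"
    MANUAL = "manual"
    INFO_ONLY = "info_only"


@dataclass(frozen=True)
class Control:
    id: str  # Same for every organization.
    display_name: str
    kind: Kind
    current_value: Any = None  # Optional.
    desired_state: Any = None  # Optional; absent on information-only controls.


def decided_by(control: Control, attestation_in_effect: bool) -> str:
    """Return what decides the control's result (hypothetical helper)."""
    if control.kind is Kind.INFO_ONLY:
        return "nothing"  # Reported, not rated.
    if control.kind is Kind.MANUAL:
        return "person"
    # Automatic: the check decides unless an attestation is in effect.
    return "person" if attestation_in_effect else "check"


# The second display name below is a placeholder.
sso = Control("sso_enabled", "Single sign-on (SSO)", Kind.AUTOMATIC)
domains = Control("allowed_invite_domains", "<display name>", Kind.INFO_ONLY)
print(decided_by(sso, attestation_in_effect=False))  # check
print(decided_by(domains, attestation_in_effect=True))  # nothing
```

Because the identifier is the same for every organization, it is the natural key for joining controls across organizations.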

### Attestations

An attestation is a person’s recorded statement of how the organization stands on a control; it is not the result of a check. Most controls can carry an attestation, automatic ones included, whatever their check’s result. An attestation has one of three values:

* Completed (`completed`): the control is in place.
* Accepted risk (`accepted_risk`): the control is not in place, and the organization accepts the risk.
* Failed (`control_failed`): the control is not in place.

People attest on the page; the API can read attestations but cannot create them. When someone attests, the page can ask a question, and it sometimes requires an answer. The page stores the answer with the attestation as its comment, up to 2,000 characters (see [Attestation retention and encryption](https://platform.claude.com/docs/en/manage-claude/compliance-security-posture/attestation-retention)). An Activity Feed activity never includes the comment or shows that one exists. The endpoint returns no comments either.

To learn who can attest, see [Roles for the Security posture page](https://platform.claude.com/docs/en/manage-claude/compliance-security-posture/roles).

When someone saves an attestation, Security posture gives it an end date 90 days after the save, unless that person chooses to save it without an end date.
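The end-date rule is simple date arithmetic. A minimal sketch follows, using UTC calendar dates, because the events reference gives `review_date` as a UTC day. The `expected_end_date` helper and its parameters are hypothetical.

```python
from datetime import date, timedelta
from typing import Optional

DEFAULT_TERM = timedelta(days=90)


def expected_end_date(saved_on: date, no_end_date: bool = False) -> Optional[date]:
    """Estimate an attestation's end date (hypothetical helper).

    Pass saved_on as a UTC day, because review_date is a UTC day.
    """
    if no_end_date:
        return None  # The person chose to save without an end date.
    return saved_on + DEFAULT_TERM


print(expected_end_date(date(2025, 1, 1)))  # 2025-04-01
print(expected_end_date(date(2025, 1, 1), no_end_date=True))  # None
```

Treat a computed date as an estimate, and prefer the recorded `review_date` wherever you have it.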

### Results

Each control has one of four results.

| Result | Meaning |
| ----- | ----- |
| Passed (`passed`) | Meets the recommended value, or an attestation of Completed or Accepted risk is in effect. |
| Failed (`failed`) | Does not meet the recommended value or is attested as Failed (`control_failed`). |
| Not attested (`not_attested`) | A manual control with no attestation in effect. |
| Descriptive (`descriptive`) | Not rated, even when attested; it covers information-only controls and controls that do not apply or could not be read. |

An accepted risk in effect counts as Passed on an automatic or manual control, even though the control is not in place. In the endpoint’s response, however, an automatic control [attested as Completed while its check fails](https://platform.claude.com/docs/en/manage-claude/compliance-security-posture/results-reference#how-an-attestation-shows-in-the-response) is `failed`.
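These rules can be read as one decision function. The sketch below is one interpretation of this section, not Anthropic’s implementation. The result and attestation identifiers come from this page; the `expected_rating` function, the `kind` labels, and the `rateable` and `in_response` flags are hypothetical.

```python
from typing import Optional


def expected_rating(
    kind: str,  # Hypothetical labels: "automatic", "manual", "info_only".
    check_passes: Optional[bool] = None,  # Meaningful for automatic controls only.
    attestation: Optional[str] = None,  # The attestation in effect, if any.
    rateable: bool = True,  # False if the control does not apply or could not be read.
    in_response: bool = False,  # True to model the endpoint's response.
) -> str:
    # Descriptive controls are not rated, even when attested.
    if kind == "info_only" or not rateable:
        return "descriptive"
    if attestation == "control_failed":
        return "failed"
    if attestation == "accepted_risk":
        return "passed"  # Passed, even though the control is not in place.
    if attestation == "completed":
        # The response reports a failing automatic check despite the attestation.
        if in_response and kind == "automatic" and not check_passes:
            return "failed"
        return "passed"
    # No attestation is in effect.
    if kind == "manual":
        return "not_attested"
    return "passed" if check_passes else "failed"


print(expected_rating("automatic", False, "accepted_risk"))  # passed
print(expected_rating("automatic", False, "completed", in_response=True))  # failed
```

As the `accepted_risk` branch shows, a `passed` result alone does not prove that a control is in place.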

### What ends an attestation

An attestation stays in effect until one of three things happens:

* Someone clears or changes it.
* Its end date (`review_date`) arrives.
* The control’s state changes: the current value of an automatic or information-only control changes, or, for an accepted risk on some automatic controls, the check passes.

Without an attestation in effect, an automatic control’s result follows its check, and a manual control is Not attested.
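The three ending conditions can be sketched as a predicate. Only `review_date` and `accepted_risk` come from this page; the function, its other parameters, and the `kind` labels are hypothetical. The sketch assumes that an attestation ends on the end date itself, and it leaves `ends_when_check_passes` to the caller because this page does not list which automatic controls behave that way.

```python
from datetime import date
from typing import Optional


def still_in_effect(
    kind: str,  # Hypothetical labels: "automatic", "manual", "info_only".
    attestation: str,
    review_date: Optional[date],  # None when saved without an end date.
    today: date,
    cleared_or_changed: bool = False,
    value_changed: bool = False,
    check_passes: bool = False,
    ends_when_check_passes: bool = False,  # True for some automatic controls only.
) -> bool:
    if cleared_or_changed:
        return False
    # Assumption: "arrives" includes the end date itself.
    if review_date is not None and today >= review_date:
        return False
    if kind in ("automatic", "info_only") and value_changed:
        return False
    if (
        kind == "automatic"
        and attestation == "accepted_risk"
        and ends_when_check_passes
        and check_passes
    ):
        return False
    return True


print(still_in_effect("manual", "completed", None, date(2025, 6, 1)))  # True
print(still_in_effect("manual", "completed", date(2025, 4, 1), date(2025, 6, 1)))  # False
```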

## Changes over time: the Activity Feed

The Activity Feed answers what changed, when, and who changed it. It records an activity when someone attests to a control, changes an attestation, or clears one. It sometimes records an activity when an attestation ends automatically.

The titles of these pages refer to the activities as events. Reading the activities requires the `read:compliance_activities` or `read:org_audit` scope. [Security posture events reference](https://platform.claude.com/docs/en/manage-claude/compliance-security-posture/events-reference) lists their fields. To collect them, see [Send Security posture events to your SIEM](https://platform.claude.com/docs/en/manage-claude/compliance-security-posture/send-events).

## Current results: the endpoint

The endpoint answers what a control’s result is at the time of the request. Use it to report across the organizations under your [parent organization](https://platform.claude.com/docs/en/manage-claude/compliance-api#how-the-compliance-api-works). Each call reads one organization and returns no history. For each control it lists, the response gives its `id`, `display_name`, and result in `rating`, using the identifiers in the [results table](https://platform.claude.com/docs/en/manage-claude/compliance-security-posture/overview#results).

Calling the endpoint requires the `read:compliance_org_data` or `read:org_audit` scope.

The page, the endpoint, and the feed do not always show the same thing, because the response leaves out some controls and some attestations. See [How an attestation shows in the response](https://platform.claude.com/docs/en/manage-claude/compliance-security-posture/results-reference#how-an-attestation-shows-in-the-response) and [Check stored Security posture events against current results](https://platform.claude.com/docs/en/manage-claude/compliance-security-posture/check-events-against-results).
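For a cross-organization report, one approach is to tally `rating` per organization and track controls that a response does not list. This is a minimal sketch that assumes you have already extracted each response’s controls into a list of dictionaries. The `id` and `rating` fields come from this page; `summarize`, the organization name, and the sample data are hypothetical and do not indicate which controls the endpoint leaves out.

```python
from collections import Counter

RATINGS = ("passed", "failed", "not_attested", "descriptive")


def summarize(controls_by_org: dict, expected_ids: set) -> dict:
    """Count ratings per organization and list controls missing from the response."""
    report = {}
    for org, controls in controls_by_org.items():
        counts = Counter(control["rating"] for control in controls)
        listed = {control["id"] for control in controls}
        report[org] = {
            "counts": {rating: counts[rating] for rating in RATINGS},
            # A control the response leaves out has an unknown result.
            "not_listed": sorted(expected_ids - listed),
        }
    return report


# Made-up sample data; one entry per call, since each call reads one organization.
sample = {
    "org-a": [
        {"id": "sso_enabled", "rating": "passed"},
        {"id": "allowed_invite_domains", "rating": "descriptive"},
    ]
}
expected = {"sso_enabled", "allowed_invite_domains", "oauth_conditional_access"}
print(summarize(sample, expected)["org-a"]["not_listed"])  # ['oauth_conditional_access']
```

Keeping unlisted controls in their own bucket stops a dashboard from counting them as passed or failed.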

## Availability

**If all three of these conditions hold: your organization is on Claude Enterprise, Security posture is available to it, and its parent organization has the Compliance API enabled,** then the Activity Feed records attestation activities for your organization, and the endpoint returns its results.

You also need a Compliance Access Key with the matching scope. These pages assume you have read [Set up the Compliance API](https://platform.claude.com/docs/en/manage-claude/compliance-api-access) and [Query the Activity Feed](https://platform.claude.com/docs/en/manage-claude/compliance-activity-feed).

**If your organization is on another plan or is a Claude Console organization,** the Activity Feed records no Security posture activities for it, and the endpoint returns 404.

**If the Security posture page has been turned off for your organization,** the endpoint returns 404 for your organization until the page is turned on. Even a key for the parent organization gets that 404.

To learn who can turn the Security posture page on, see [Roles for the Security posture page](https://platform.claude.com/docs/en/manage-claude/compliance-security-posture/roles).

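For some organizations, the endpoint returns 404 even when the organization is on Claude Enterprise, Security posture is available to it, its parent organization has the Compliance API enabled, and the page has not been turned off.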
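Because a 404 has several possible causes, a collector that loops over organizations can record it as “no results available” and continue. In this sketch, `fetch` is a hypothetical function that you supply to call the endpoint for one organization and return the HTTP status with the list of controls. The `collect` helper, the organization IDs, and treating 200 as the only success status are also assumptions.

```python
from typing import Callable, Iterable


def collect(org_ids: Iterable[str], fetch: Callable[[str], tuple]) -> tuple:
    """Read results one organization at a time, setting 404s aside."""
    results, unavailable = {}, []
    for org_id in org_ids:
        status, controls = fetch(org_id)  # Hypothetical: (HTTP status, controls).
        if status == 404:
            # Plan, page turned off, or another cause: no results, not a failed control.
            unavailable.append(org_id)
        elif status == 200:  # Assumed success status.
            results[org_id] = controls
        else:
            raise RuntimeError(f"unexpected status {status} for {org_id}")
    return results, unavailable


# Stand-in for a real HTTP call, using made-up data.
def fake_fetch(org_id: str) -> tuple:
    if org_id == "org-b":
        return 404, None
    return 200, [{"id": "sso_enabled", "rating": "passed"}]


found, skipped = collect(["org-a", "org-b"], fake_fetch)
print(skipped)  # ['org-b']
```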

## Who can see who attested

Each attestation activity that a person caused records their user ID, their email address at the time, and the request’s IP address and user agent. Any key that covers the organization and holds `read:compliance_activities` or `read:org_audit` can read these values, even after the person leaves the organization or their account is deleted. Deleting the organization does not remove these activities from the Activity Feed, which retains activities for 6 years. The organization’s own keys stop working when the organization is deleted.

Any key that holds either `read:org_audit` or both `read:compliance_org_data` and `read:compliance_user_data` can read the user ID of the person who attested in the endpoint’s `attested_by` field, where the endpoint returns it. This includes attestations made before you had access.
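The scope rules on this page can be sketched as one check, which may help when you review what a key exposes. The scope names and `attested_by` come from this page; the `readable` helper and its other output keys are hypothetical. The sketch looks only at scopes and assumes the key covers the organization.

```python
def readable(scopes: set) -> dict:
    """Report what a key's scopes allow it to read (hypothetical helper).

    Assumption: the key covers the organization in question.
    """
    audit = "read:org_audit" in scopes  # Sufficient for all three reads.
    return {
        # Activity Feed activities, including who caused them.
        "activities": audit or "read:compliance_activities" in scopes,
        # Current results from the endpoint.
        "results": audit or "read:compliance_org_data" in scopes,
        # Without read:org_audit, both scopes are required.
        "attested_by": audit
        or {"read:compliance_org_data", "read:compliance_user_data"} <= scopes,
    }


print(readable({"read:compliance_org_data"}))
# {'activities': False, 'results': True, 'attested_by': False}
```

Under these rules, a dashboard key with only `read:compliance_org_data` can read results without seeing who attested.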

These values are personal data, and your copies outlive the person’s membership in the organization. Before you collect this data, tell the people who attest.
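One way to limit what your copies hold is to drop the fields you do not need and replace user IDs with a keyed hash (HMAC-SHA256) before storage. This technique is a suggestion, not something the Compliance API does. In the endpoint's response, `attested_by` is an object with `type` and `user_id` inside a control's `attestation`. The `minimize` helper is hypothetical and works on that object, so check the events reference for the activity fields.

```python
import hashlib
import hmac

# Field names from the attested_by object; any other field is dropped.
KEEP = {"type", "user_id"}
PSEUDONYMIZE = ("user_id",)


def minimize(record: dict, key: bytes) -> dict:
    """Return a copy without dropped fields and with user IDs pseudonymized."""
    out = {name: value for name, value in record.items() if name in KEEP}
    for name in PSEUDONYMIZE:
        if out.get(name) is not None:  # The user ID is a string.
            digest = hmac.new(key, out[name].encode("utf-8"), hashlib.sha256)
            out[name] = digest.hexdigest()
    return out


# Made-up record; load the key from your secret store in practice.
record = {"type": "user_actor", "user_id": "user-1"}
print(sorted(minimize(record, b"example-key")))  # ['type', 'user_id']
```

The same ID and key always yield the same hash, so you can still group activities by person. The hashed IDs remain linkable to a person, so continue to handle them as personal data.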

## What Anthropic stores when someone attests

Anthropic stores a control’s latest attestation and any comment saved with it. It stores attestations even if your organization uses customer-managed encryption keys, zero data retention for Claude Code, or a HIPAA-ready Enterprise plan. For retention, encryption, and limits on saving comments, see [Attestation retention and encryption](https://platform.claude.com/docs/en/manage-claude/compliance-security-posture/attestation-retention).