---
title: Attestation retention and encryption
url: https://platform.claude.com/docs/en/manage-claude/compliance-security-posture/attestation-retention
description: Look up what Anthropic stores when someone attests on the Security posture page, for how long, and how your data-handling settings apply.
---

This page lists the storage rules for [Security posture attestations](https://platform.claude.com/docs/en/manage-claude/compliance-security-posture/overview#attestations), which record where your organization stands on a security control.

## What Anthropic stores

Anthropic stores a control’s latest attestation in two parts: its fields and its comment.

The **fields** include:

* The control
* The attestation’s value: Completed, Accepted risk, or Failed
* When the attestation was made, and any end date
* The account of the person who attested
* In some cases, a copy of the current value of an [automatic or information-only control](https://platform.claude.com/docs/en/manage-claude/compliance-security-posture/overview#controls), taken when the person attested

When someone attests, the Security posture page in claude.ai can ask them a question. The **comment** is their written answer, saved with the attestation.
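
The two parts can be pictured as a small data model. This is a minimal sketch for illustration, not Anthropic’s storage schema: every class name, field name, type, and sample value is hypothetical, and only the three attestation values come from this page.

```python
from dataclasses import dataclass
from datetime import datetime, timezone
from enum import Enum
from typing import Optional


class AttestationValue(Enum):
    """The three values an attestation can have."""

    COMPLETED = "Completed"
    ACCEPTED_RISK = "Accepted risk"
    FAILED = "Failed"


# Hypothetical names and types, not Anthropic's schema.
@dataclass(frozen=True)
class AttestationFields:
    control: str
    value: AttestationValue
    attested_at: datetime
    attested_by: Optional[str]  # Account of the person who attested
    ends_at: Optional[datetime] = None  # Set only if there is an end date
    control_value_copy: Optional[str] = None  # Taken only in some cases


@dataclass(frozen=True)
class StoredAttestation:
    fields: AttestationFields
    comment: Optional[str] = None  # Written answer, if one was saved


# Keying by control holds one attestation (the latest) per control.
latest: dict[str, StoredAttestation] = {}

example = StoredAttestation(
    fields=AttestationFields(
        control="example-control",  # Hypothetical control name
        value=AttestationValue.ACCEPTED_RISK,
        attested_at=datetime(2025, 1, 15, tzinfo=timezone.utc),
        attested_by="example-account",  # Hypothetical account
    ),
    comment="Example answer.",
)
latest[example.fields.control] = example
```

The sketch keeps the comment apart from the fields because some events and settings treat the two parts differently.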

## How long Anthropic stores an attestation

Anthropic stores the fields and the comment until someone clears the attestation, or until Anthropic deletes them along with your organization. Other events affect the two parts as follows:

| Event | Fields | Comment |
| ----- | ----- | ----- |
| Someone attests again, unless the [save is refused](https://platform.claude.com/docs/en/manage-claude/compliance-security-posture/refused-saves) | Replaced | Kept, replaced, or deleted |
| The attestation [reaches its end date or ends automatically](https://platform.claude.com/docs/en/manage-claude/compliance-security-posture/overview#what-ends-an-attestation) | Kept | Kept |
| Your organization’s custom conversation retention period passes | Kept | Kept |
| The account of the person who attested is deleted | Kept without the person’s account | Kept |
| Security posture is [turned off or not available to your organization](https://platform.claude.com/docs/en/manage-claude/compliance-security-posture/overview#availability) | Kept | Kept |

While Security posture is turned off or not available, nobody can see or clear attestations or comments on the Security posture page.

If an error occurs while someone clears or replaces an attestation, its comment might remain stored.
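
The retention rules above can be sketched as a function from an event to what remains stored. This is a minimal sketch, assuming the event completes without an error; the `Event`, `Stored`, and `after_event` names are hypothetical. It leaves out attesting again, because the comment can then be kept, replaced, or deleted.

```python
from dataclasses import dataclass, replace
from enum import Enum, auto
from typing import Optional


# Hypothetical event names, one for each rule modeled here.
class Event(Enum):
    CLEARED = auto()
    DELETED_WITH_ORGANIZATION = auto()
    ENDED = auto()  # End date reached, or ended automatically
    RETENTION_PERIOD_PASSED = auto()  # Custom conversation retention period
    ATTESTER_ACCOUNT_DELETED = auto()
    FEATURE_OFF_OR_UNAVAILABLE = auto()


# Hypothetical, simplified record: two fields plus the comment.
@dataclass(frozen=True)
class Stored:
    value: str
    account: Optional[str]
    comment: Optional[str]


def after_event(stored: Stored, event: Event) -> Optional[Stored]:
    """Return what remains stored, or None if the attestation is deleted.

    Assumes no error occurs while clearing.
    """
    if event in (Event.CLEARED, Event.DELETED_WITH_ORGANIZATION):
        return None
    if event is Event.ATTESTER_ACCOUNT_DELETED:
        # Only the account is dropped; other fields and the comment stay.
        return replace(stored, account=None)
    # The remaining events leave both parts unchanged.
    return stored


record = Stored(value="Completed", account="example-account", comment="Done.")
remaining = {event: after_event(record, event) for event in Event}
```

In this model, an attestation that has ended is still stored in full. Only clearing it or deleting it with the organization removes it.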

The [Activity Feed](https://platform.claude.com/docs/en/manage-claude/compliance-activity-feed) can hold a separate record of who attested. That record [never includes the comment](https://platform.claude.com/docs/en/manage-claude/compliance-security-posture/events-reference#what-the-feed-does-not-record). Clearing or replacing the attestation does not delete the record, and neither does deleting your organization or the account of the person who attested. To learn how long the feed keeps it, see [Who can see who attested](https://platform.claude.com/docs/en/manage-claude/compliance-security-posture/overview#who-can-see-who-attested).
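
One way to see that the feed record outlives the attestation is to model the two as separate records. This minimal sketch shows the case where the feed holds a record of each attestation and attesting again replaces the comment. The `PostureModel` class, its methods, and the record shapes are hypothetical and do not show the Activity Feed’s event format.

```python
from dataclasses import dataclass, field
from typing import Optional


# Hypothetical model, not an Anthropic API or event format.
@dataclass
class PostureModel:
    attestations: dict[str, dict] = field(default_factory=dict)
    feed: list[dict] = field(default_factory=list)

    def attest(self, control: str, account: str, comment: Optional[str]) -> None:
        # Attesting again can keep, replace, or delete the comment. This shows replace.
        self.attestations[control] = {"account": account, "comment": comment}
        # The feed can hold a record of who attested. It never includes the comment.
        self.feed.append({"control": control, "account": account})

    def clear(self, control: str) -> None:
        # Clearing removes the attestation and does not delete the feed record.
        self.attestations.pop(control, None)


model = PostureModel()
model.attest("example-control", "account-a", "First answer.")
model.attest("example-control", "account-b", "Second answer.")
model.clear("example-control")
```

After these calls, the model holds no attestation, but its feed still names both accounts.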

## How data-handling settings apply

Anthropic still stores attestations when your organization uses any of the following data-handling settings. None of them shortens how long Anthropic stores the fields or a saved comment.

| Setting | Fields | Comment |
| ----- | ----- | ----- |
| [Customer-managed encryption keys](https://platform.claude.com/docs/en/manage-claude/cmek) (CMEK) | Stored, not encrypted with your key | Stored, encrypted with your key |
| [Zero data retention](https://code.claude.com/docs/en/zero-data-retention) (ZDR) for Claude Code | Stored | Stored |
| [HIPAA-ready Enterprise plan](https://support.claude.com/en/articles/13296973-hipaa-ready-enterprise-plans) | Stored | Usually [cannot be saved](https://platform.claude.com/docs/en/manage-claude/compliance-security-posture/attestation-retention#if-your-organization-cannot-save-comments). Any saved comment is stored. |

With CMEK, your key might not take effect as soon as you set it up. A comment saved before [your key takes effect](https://platform.claude.com/docs/en/manage-claude/cmek-how-it-works#when-your-key-takes-effect) stays under Anthropic’s key.
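
The CMEK rules depend on which part is stored and when it was saved. The following minimal sketch assumes you know when your key took effect. The function name, its parameters, and the dates are hypothetical.

```python
from datetime import datetime, timezone
from typing import Literal, Optional


def encrypted_with_your_key(
    part: Literal["fields", "comment"],
    saved_at: datetime,
    key_effective_at: Optional[datetime],
) -> bool:
    """Hypothetical check. key_effective_at is None if your key is not in effect."""
    if part == "fields":
        return False  # Fields are not encrypted with your key.
    if key_effective_at is None:
        return False
    # A comment saved before your key takes effect stays under Anthropic's key.
    return saved_at >= key_effective_at


# Hypothetical dates: the key is set up on March 1 and takes effect on March 3.
effective = datetime(2025, 3, 3, tzinfo=timezone.utc)
before = datetime(2025, 3, 2, tzinfo=timezone.utc)
after = datetime(2025, 3, 4, tzinfo=timezone.utc)

early_comment = encrypted_with_your_key("comment", before, effective)  # False
late_comment = encrypted_with_your_key("comment", after, effective)  # True
late_fields = encrypted_with_your_key("fields", after, effective)  # False
```

The check compares against the time the key takes effect, not the time you set it up, so the comment saved on March 2 stays under Anthropic’s key.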

## If your organization cannot save comments

If your organization cannot save comments, the Security posture page displays no comment box and asks for no answer when someone attests. Some data-handling settings, such as those of a HIPAA-ready Enterprise plan, can have this effect. Such a setting applies even if you also use CMEK or ZDR for Claude Code.

A comment saved before those settings applied remains stored, but the page hides it. To protect a hidden comment, the page [usually refuses to save](https://platform.claude.com/docs/en/manage-claude/compliance-security-posture/refused-saves#if-your-organization-cannot-see-the-comment) when someone attests to that control again.

<Warning>
  An attestation made before those settings applied might have a hidden comment. Clearing the attestation deletes that comment, and attesting again can delete it if the save is not refused. If you might need the comment, contact your Anthropic account team first.
</Warning>
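
Before clearing or attesting again, you could list the attestations that might have a hidden comment. This minimal sketch assumes you keep your own record of when each control was last attested and when the settings applied; the function name, its inputs, and the sample data are hypothetical.

```python
from datetime import date
from typing import Optional


def might_have_hidden_comment(
    attested_on: dict[str, date],
    settings_applied_on: Optional[date],
) -> list[str]:
    """Hypothetical helper: return controls to review before clearing or attesting again.

    settings_applied_on is None if no setting prevents saving comments.
    """
    if settings_applied_on is None:
        return []
    # Assumption: same-day attestations are flagged too, because a date alone
    # cannot show whether the attestation or the settings came first.
    return sorted(
        control
        for control, day in attested_on.items()
        if day <= settings_applied_on
    )


# Hypothetical control names and dates.
history = {
    "control-a": date(2025, 1, 10),
    "control-b": date(2025, 6, 20),
    "control-c": date(2025, 4, 1),
}
to_review = might_have_hidden_comment(history, date(2025, 4, 1))
print(to_review)  # ['control-a', 'control-c']
```

A flagged control does not necessarily have a comment. The list only shows where one might exist.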