---
title: Check stored Security posture events against current results
url: https://platform.claude.com/docs/en/manage-claude/compliance-security-posture/check-events-against-results
description: Once a day, compare the attestation activities your SIEM has stored with the endpoint's current results and decide which mismatches need a person.
---

<Note>
  To enable the Compliance API, see [Set up the Compliance API](https://platform.claude.com/docs/en/manage-claude/compliance-api-access).
</Note>

The Activity Feed can deliver an activity late, and the endpoint keeps no history, so each source can show a change that the other does not. A daily comparison finds what your security information and event management (SIEM) store lacks. The feed also does not record every change (see [What the feed does not record](https://platform.claude.com/docs/en/manage-claude/compliance-security-posture/events-reference#what-the-feed-does-not-record)), so an attestation can be older than the feed’s first activity for its security control. In rare cases, a change has no activity at all. If you only report current results, you do not need this check.

You need a Compliance Access Key that covers the organization. The key needs either `read:compliance_org_data` for the endpoint plus `read:compliance_activities` for the Activity Feed, or `read:org_audit`, which covers both.

## Run the check

Start each run after the day’s [daily re-read](https://platform.claude.com/docs/en/manage-claude/compliance-security-posture/send-events#re-read-15-days-once-a-day) completes, so that late activities are stored.

1. List the linked organizations with [List organizations](https://platform.claude.com/docs/en/manage-claude/compliance-org-data#list-organizations). You get the `uuid` of each.
2. [Call the endpoint](https://platform.claude.com/docs/en/manage-claude/compliance-security-posture/results-reference#request) once for each organization. You get a 200, except that an organization the endpoint does not serve returns a 404 on every run (see [Security posture availability](https://platform.claude.com/docs/en/manage-claude/compliance-security-posture/overview#availability)). A 404 means the organization is not read on this run. Keep a list of the organizations that return a 200, each with the `evaluated_at` of its first 200; that time marks your first run for the organization.
3. Set aside what the [set-aside rules](https://platform.claude.com/docs/en/manage-claude/compliance-security-posture/check-events-against-results#set-aside-what-cannot-be-compared) list.
4. Group the organization’s remaining stored attestation activities by security control and take the newest by `created_at` for each. You get one activity for each control, or none.
5. For each control that is left, find its row in [the decision table](https://platform.claude.com/docs/en/manage-claude/compliance-security-posture/check-events-against-results#decide-what-each-mismatch-means). You get Match, Expected, or Look into.
6. Act on a Look into only when the next run that reads the organization shows it again. There are two exceptions: act on row 6 at once, and for rows 10 and 11 follow the [placeholder rules](https://platform.claude.com/docs/en/manage-claude/compliance-security-posture/check-events-against-results#keep-a-placeholder-where-the-two-sources-cannot-be-matched) instead. A run that did not read the organization neither counts toward the wait nor restarts it.
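
The bookkeeping in steps 2 and 4 can be sketched as follows. This is a minimal sketch, assuming that you hold activities as dictionaries and that `evaluated_at` sits at the top level of the response body. The function names, the `first_runs` store, and the sample values are hypothetical.

```python
from datetime import datetime
from typing import Optional


def parse_time(value: str) -> datetime:
    # Python versions before 3.11 reject a trailing "Z", so spell out the offset.
    return datetime.fromisoformat(value.replace("Z", "+00:00"))


def record_read(first_runs: dict, org_uuid: str, http_status: int,
                body: Optional[dict]) -> bool:
    """Step 2 (hypothetical helper): return True if this run read the organization."""
    if http_status != 200:
        return False
    # Assumption: evaluated_at is a top-level field. Only the first 200 is kept.
    first_runs.setdefault(org_uuid, body["evaluated_at"])
    return True


def newest_by_control(activities: list, org_uuid: str) -> dict:
    """Step 4 (hypothetical helper): newest stored activity for each control."""
    newest = {}
    for activity in activities:
        if activity["organization_uuid"] != org_uuid:
            continue
        current = newest.get(activity["control"])
        if current is None or (parse_time(activity["created_at"])
                               > parse_time(current["created_at"])):
            newest[activity["control"]] = activity
    return newest


# Hypothetical sample: the newer activity was stored before the older one.
stored = [
    {"organization_uuid": "org-a", "control": "directory_sync_enabled",
     "action": "renewed", "created_at": "2026-10-21T09:00:00.000000Z"},
    {"organization_uuid": "org-a", "control": "directory_sync_enabled",
     "action": "attested", "created_at": "2026-10-20T15:04:00.220114Z"},
]
print(newest_by_control(stored, "org-a")["directory_sync_enabled"]["action"])  # renewed
```

Selecting by `created_at` rather than by storage order matters because the feed can deliver an activity late.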

Pace your calls, and handle a 429 as [429 Too Many Requests](https://platform.claude.com/docs/en/manage-claude/compliance-errors#429-too-many-requests) describes. An organization whose calls still fail after your retries is not read on this run; do not treat a failed call as a change.
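
One way to track the wait in step 6 is a small counter for each organization and control. This sketch assumes that "shows it again" means the same row number, and that you act only once while a mismatch stays on the same row. The class name and the returned strings are hypothetical.

```python
from dataclasses import dataclass
from typing import Optional

LOOK_INTO = {6, 10, 11, 13, 14, 15, 17}  # rows whose verdict is Look into


@dataclass
class MismatchWait:
    """Hypothetical tracker for one control in one organization."""
    row: Optional[int] = None
    runs: int = 0  # consecutive counted runs on the same row

    def observe(self, row: Optional[int]) -> str:
        # None means a 404 or a failed call: it neither counts nor restarts the wait.
        if row is None:
            return "skip"
        # Assumption: "shows it again" means the same row number.
        self.runs = self.runs + 1 if row == self.row else 1
        self.row = row
        if row not in LOOK_INTO:
            return "none"
        if row == 6:
            return "act" if self.runs == 1 else "none"  # no wait for row 6
        if row in (10, 11):
            return "placeholder rules"
        # First sighting waits, the second acts, later ones stay quiet.
        return {1: "wait", 2: "act"}.get(self.runs, "none")


wait = MismatchWait()
print([wait.observe(row) for row in (13, None, 13, 13)])
# ['wait', 'skip', 'act', 'none']
```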

## Match the fields

Match an entry in the response to a stored activity with these fields.

| In the response | In the activity | How they relate |
| ----- | ----- | ----- |
| `organization_id` | `organization_uuid` | The same value; the activity’s own `organization_id` has the `org_` prefix. |
| `controls[].id` | `control` | The same identifier, except as in [rule S2](https://platform.claude.com/docs/en/manage-claude/compliance-security-posture/check-events-against-results#set-aside-what-cannot-be-compared). |
| `attestation.attested_at` | `created_at` of the newest `attested`, `changed`, or `renewed` activity | The same time where the response shows the attestation; compare as times, not strings. |
| `status` | `status` | While the attestation is in effect, `attested_completed` pairs with `completed`, and `attested_accepted_risk` and `failed_check_accepted_risk` with `accepted_risk`; nothing pairs with `control_failed`. |
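
The time and status rows of this table can be sketched as two small helpers. The pairs come from the table; the helper names are hypothetical, and the `+02:00` timestamp is an invented value that only shows why a string comparison can fail.

```python
from datetime import datetime

# Response status -> activity status, while the attestation is in effect.
PAIRS = {
    "attested_completed": "completed",
    "attested_accepted_risk": "accepted_risk",
    "failed_check_accepted_risk": "accepted_risk",
}


def same_time(attested_at: str, created_at: str) -> bool:
    """Hypothetical helper: compare two timestamps as instants, not as strings."""
    def parse(value: str) -> datetime:
        return datetime.fromisoformat(value.replace("Z", "+00:00"))
    return parse(attested_at) == parse(created_at)


def statuses_pair(response_status: str, activity_status: str) -> bool:
    """Hypothetical helper: control_failed is never a value in PAIRS, so it never pairs."""
    return response_status in PAIRS and PAIRS[response_status] == activity_status


# Assumption: the second timestamp is an invented spelling of the same instant.
print(same_time("2026-10-20T15:04:00.220114Z",
                "2026-10-20T17:04:00.220114+02:00"))                  # True
print(statuses_pair("failed_check_accepted_risk", "accepted_risk"))   # True
print(statuses_pair("failed", "control_failed"))                      # False
```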

## Set aside what cannot be compared

Before you compare, set these aside.

| # | What | Rule |
| ----- | ----- | ----- |
| S1 | A stored attestation activity whose `action` is not `attested`, `changed`, `renewed`, `cleared`, or `lapsed` | Leave it out of the whole check; flag each new `action` value for review once. |
| S2 | A stored attestation activity that names `mdm_cowork_required_organization` | Count it as one for `mdm_chat_required_organization`. |
| S3 | A stored attestation activity whose control has no entry in the response | Nothing to compare; report the control as not in the response, never as Passed (`passed`). |
| S4 | An entry whose `status` is `descriptive`, `not_applicable`, or `not_evaluated` | Skip it; a run on which it is `not_evaluated` does not count for that control. |
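
Rules S1 to S4 can be applied in one pass. This is a minimal sketch, assuming dictionaries for activities and entries. The function name, the `flagged_actions` set that you persist between runs, and the values that start with `example_` are hypothetical.

```python
KNOWN_ACTIONS = {"attested", "changed", "renewed", "cleared", "lapsed"}
ALIASES = {"mdm_cowork_required_organization": "mdm_chat_required_organization"}
SKIPPED = {"descriptive", "not_applicable", "not_evaluated"}


def set_aside(activities: list, controls: list, flagged_actions: set) -> dict:
    """Hypothetical helper that applies rules S1 to S4 for one organization."""
    entries = {entry["id"]: entry for entry in controls}
    kept, new_actions, not_in_response = [], set(), set()
    for activity in activities:
        if activity["action"] not in KNOWN_ACTIONS:  # S1: leave out, flag once
            if activity["action"] not in flagged_actions:
                new_actions.add(activity["action"])
            continue
        control = ALIASES.get(activity["control"], activity["control"])  # S2
        if control not in entries:  # S3: report as missing, never as passed
            not_in_response.add(control)
            continue
        kept.append({**activity, "control": control})
    flagged_actions.update(new_actions)
    # S4: drop skipped entries and the activities that belong to them.
    comparable = {cid: e for cid, e in entries.items() if e["status"] not in SKIPPED}
    return {
        "entries": comparable,
        "activities": [a for a in kept if a["control"] in comparable],
        "flag_actions": new_actions,
        "not_in_response": not_in_response,
    }


# Assumption: values that start with "example_" are invented for illustration.
result = set_aside(
    [{"control": "mdm_cowork_required_organization", "action": "attested"},
     {"control": "example_missing_control", "action": "cleared"},
     {"control": "allowed_invite_domains", "action": "example_new_action"}],
    [{"id": "mdm_chat_required_organization", "status": "attested_completed"},
     {"id": "allowed_invite_domains", "status": "descriptive"}],
    set(),
)
print(list(result["entries"]))  # ['mdm_chat_required_organization']
```

S2 runs before S3 so that a renamed activity is matched to its entry instead of being reported as missing.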

## Decide what each mismatch means

Each control that is left fits exactly one row. In this table, treat a `null` `state` as `in_force`.

| # | Newest stored activity | Entry in the response | Verdict | What to do |
| ----- | ----- | ----- | ----- | ----- |
| 1 | `attested`, `changed`, or `renewed` | `attested_at` equals its `created_at`; `state` is `in_force`; `status` pairs with its value. | Match | Nothing. |
| 2 | `cleared` | `attestation` is `null`, except as in row 11. | Match | Nothing. |
| 3 | `lapsed`, with Accepted risk (`accepted_risk`) | `attestation` is `null` or has the earlier activity’s time with `state` `check_passing` or `setting_changed`. | Match | Nothing. |
| 4 | `lapsed`, with `completed` or `control_failed` | `attestation` is `null`. | Match | Nothing. |
| 5 | `attested`, `changed`, or `renewed` | `attested_at` equals its `created_at`; `state` is `review_due`, `check_passing`, or `setting_changed`. | Expected | Not in effect: act once on each new state, without waiting for an activity; a return to `in_force` resets this. |
| 6 | `attested`, `changed`, or `renewed`, with Completed (`completed`) and a `created_at` later than your first run | On the first run that compares the activity, `attestation` is `null`, and `status` is `failed` with a `current_value`. | Look into | The Security posture page may show a failing check as Passed: flag for review, with no wait. |
| 7 | `attested`, `changed`, or `renewed`, with `completed` | `attestation` is `null`; `status` is neither `not_attested` nor `failed` with a `null` `current_value`; row 6 does not fit. | Expected | Nothing to compare; the response never shows it. |
| 8 | `attested`, `changed`, or `renewed`, as Failed (`control_failed`) | `attestation` is `null`; `status` is one of three: `failed`; any status that the automatic check gives; or, from the end date (`review_date`, in UTC) on, `not_attested`. | Expected | Nothing to compare; act once when `status` leaves `failed` from the end date on. |
| 9 | `attested`, `changed`, or `renewed`, with `accepted_risk` | `attestation` is `null`, and `status` is `passed`, `matches_profile`, or `exceeds_baseline`. | Expected | Store a placeholder ([placeholder rule 7](https://platform.claude.com/docs/en/manage-claude/compliance-security-posture/check-events-against-results#keep-a-placeholder-where-the-two-sources-cannot-be-matched)). |
| 10 | None, or every stored activity is older than `attested_at` | `attestation` is present. | Look into | Follow the placeholder rules. |
| 11 | None, or one whose value is not `control_failed` | `current_value` is `null`, and `status` is `failed`. | Look into | Your store lacks an attestation as Failed (`control_failed`): follow the placeholder rules and act once when `status` leaves `failed`. |
| 12 | `attested`, `changed`, `renewed`, or `cleared`, newer than `attested_at`, with another activity from almost the same time | `attestation` is present. | Expected | Changes made at almost the same time can be stored in either order. |
| 13 | The same, with no such second activity | `attestation` is present. | Look into | Contact Anthropic support, once. |
| 14 | `attested`, `changed`, or `renewed` | `attested_at` equals its `created_at`; `state` is `in_force`; `status` does not pair with its value. | Look into | Contact Anthropic support, once. |
| 15 | `attested`, `changed`, or `renewed`; no earlier row fits | `attestation` is `null`. | Look into | Most likely cleared: store a placeholder ([placeholder rule 7](https://platform.claude.com/docs/en/manage-claude/compliance-security-posture/check-events-against-results#keep-a-placeholder-where-the-two-sources-cannot-be-matched)) and flag for review once. |
| 16 | None | `attestation` is `null`, and row 11 does not fit. | Match | Nothing. |
| 17 | Any other | Any other. | Look into | Flag for review once. |
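
The table can be sketched as an ordered list of conditions. This is one reading under stated assumptions, not a reference implementation: it takes the first row that fits, it expects timestamps already parsed, and it takes the statuses that the automatic check gives (row 8) from the Results reference. The `Context` class and its fields are hypothetical, and you decide what "almost the same time" means when you set `near_twin`.

```python
from dataclasses import dataclass
from datetime import datetime, timezone
from typing import Optional

SETS = {"attested", "changed", "renewed"}
PASSING = {"passed", "matches_profile", "exceeds_baseline"}
AUTOMATIC = PASSING | {"failed", "review"}
PAIRS = {"attested_completed": "completed",
         "attested_accepted_risk": "accepted_risk",
         "failed_check_accepted_risk": "accepted_risk"}


@dataclass
class Context:
    """Hypothetical facts that your own store supplies."""
    first_run: datetime
    first_comparison: bool = False           # row 6: first run comparing this activity
    past_end_date: bool = False              # row 8: on or after review_date, in UTC
    near_twin: bool = False                  # row 12: another activity at almost the same time
    earlier_time: Optional[datetime] = None  # row 3: created_at of the earlier activity


def find_row(act: Optional[dict], entry: dict, ctx: Context) -> int:
    att, status = entry["attestation"], entry["status"]
    action = act["action"] if act else None
    value = act.get("status") if act else None
    sets, gone = action in SETS, att is None
    state = None if gone else (att["state"] or "in_force")  # null state is in_force
    same = sets and not gone and act["created_at"] == att["attested_at"]
    newer = (not gone and action in SETS | {"cleared"}
             and act["created_at"] > att["attested_at"])
    bare_fail = status == "failed" and entry["current_value"] is None
    row_11 = bare_fail and value != "control_failed"
    fits = {
        1: same and state == "in_force" and status in PAIRS and PAIRS[status] == value,
        2: action == "cleared" and gone and not row_11,
        3: action == "lapsed" and value == "accepted_risk" and (
            gone or (att["attested_at"] == ctx.earlier_time
                     and state in {"check_passing", "setting_changed"})),
        4: action == "lapsed" and value in {"completed", "control_failed"} and gone,
        5: same and state in {"review_due", "check_passing", "setting_changed"},
        6: sets and value == "completed" and act["created_at"] > ctx.first_run
           and ctx.first_comparison and gone and status == "failed" and not bare_fail,
        7: sets and value == "completed" and gone
           and status != "not_attested" and not bare_fail,
        8: sets and value == "control_failed" and gone and (
            status in AUTOMATIC or (ctx.past_end_date and status == "not_attested")),
        9: sets and value == "accepted_risk" and gone and status in PASSING,
        10: not gone and (act is None or act["created_at"] < att["attested_at"]),
        11: row_11,
        12: newer and ctx.near_twin,
        13: newer,
        14: same and state == "in_force",
        15: sets and gone,
        16: act is None and gone,
    }
    # Assumption: rows are read top to bottom and the first fit wins.
    return next((row for row, ok in fits.items() if ok), 17)


def verdict(row: int) -> str:
    if row in {1, 2, 3, 4, 16}:
        return "Match"
    return "Expected" if row in {5, 7, 8, 9, 12} else "Look into"


t = datetime(2026, 10, 20, 15, 4, 0, 220114, tzinfo=timezone.utc)
row = find_row({"action": "attested", "status": "accepted_risk", "created_at": t},
               {"status": "failed_check_accepted_risk", "current_value": "Off",
                "attestation": {"attested_at": t, "state": "in_force"}},
               Context(first_run=t))
print(row, verdict(row))  # 1 Match
```

Because the function receives only the newest activity, "every stored activity is older than `attested_at`" in row 10 reduces to one comparison.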

## Keep a placeholder where the two sources cannot be matched

A placeholder stands in for what one of the two sources lacks. Keep it apart from your stored activities. For rows 10 and 11, read the feed again, then store and flag the placeholder only if no matching activity arrives within 15 days, the reach of the [daily re-read](https://platform.claude.com/docs/en/manage-claude/compliance-security-posture/send-events#re-read-15-days-once-a-day). On your first run, store the placeholder at once, with no review.
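
The 15-day wait can be sketched as a single function, called on each run where the re-read found nothing. The function name, the returned strings, and the sample dates are hypothetical, and treating exactly 15 days as elapsed is an assumption.

```python
from datetime import datetime, timedelta, timezone

REREAD_REACH = timedelta(days=15)


def placeholder_step(wait_start: datetime, run_time: datetime, first_run: bool) -> str:
    """Hypothetical helper for rows 10 and 11.

    wait_start is attested_at for row 10, or the first run that shows the
    status for row 11.
    """
    if first_run:
        return "store, no review"
    # Assumption: a gap of exactly 15 days counts as elapsed.
    if run_time - wait_start >= REREAD_REACH:
        return "store and flag"
    return "read the feed again"


start = datetime(2026, 10, 20, tzinfo=timezone.utc)  # hypothetical date
print(placeholder_step(start, start + timedelta(days=3), False))   # read the feed again
print(placeholder_step(start, start + timedelta(days=16), False))  # store and flag
```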

Row 10 placeholders, keyed on the control and `attested_at`:

1. Read the feed again from your newest stored activity for the control, or from `attested_at` inclusive if you have stored none. The 15 days count from `attested_at`. Build the placeholder from the entry and mark it as having no activity. In the decision table, read it as an `attested` activity created at that `attested_at`, with the value that pairs with its `status`, if any.
2. On each run that shows the attestation, update its `status` and `state`.
3. When an activity arrives whose `created_at` equals that `attested_at`, replace the placeholder with it.
4. When two runs in a row do not show the attestation, resolve the placeholder. Flag the resolution for review unless a newer stored activity or an unresolved row 10 mismatch for the control explains it, or both runs show `descriptive`.
5. A run that did not read the organization, or shows `not_evaluated`, neither counts toward nor restarts those two runs.
6. If the attestation shows again, reopen the same placeholder.
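
Rules 2 to 6 can be sketched as a small state machine. This assumes parsed timestamps and that you compute `explained` yourself from your stored activities and open row 10 mismatches. The class, its methods, the returned strings, and the sample values are hypothetical.

```python
from dataclasses import dataclass, field
from datetime import datetime, timezone
from typing import Optional


@dataclass
class Row10Placeholder:
    """Hypothetical record keyed on (control, attested_at)."""
    control: str
    attested_at: datetime
    status: Optional[str] = None
    state: Optional[str] = None
    resolved: bool = False
    absent: list = field(default_factory=list)  # statuses of runs without the attestation

    def replaced_by(self, activity: dict) -> bool:
        """Rule 3: the real activity has arrived."""
        return (activity["control"] == self.control
                and activity["created_at"] == self.attested_at)

    def observe(self, entry: Optional[dict], explained: bool = False) -> str:
        # Rule 5: entry is None when the run did not read the organization.
        if entry is None or entry["status"] == "not_evaluated":
            return "skip"
        att = entry["attestation"]
        if att is not None and att["attested_at"] == self.attested_at:
            outcome = "reopened" if self.resolved else "updated"  # rules 6 and 2
            self.status, self.state = entry["status"], att["state"] or "in_force"
            self.resolved = False
            self.absent.clear()
            return outcome
        if self.resolved:
            return "none"
        self.absent.append(entry["status"])
        if len(self.absent) < 2:
            return "wait"
        self.resolved = True  # rule 4; assumption: the caller computes `explained`
        quiet = explained or all(s == "descriptive" for s in self.absent)
        return "resolved" if quiet else "resolved, flag for review"


t = datetime(2026, 10, 1, tzinfo=timezone.utc)  # hypothetical time
gone = {"status": "not_attested", "attestation": None}
back = {"status": "attested_completed", "attestation": {"attested_at": t, "state": None}}
holder = Row10Placeholder("oauth_conditional_access", t)
print([holder.observe(e) for e in (gone, None, gone, back)])
# ['wait', 'skip', 'resolved, flag for review', 'reopened']
```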

Row 9, 11, and 15 placeholders, keyed on the control alone:

7. For row 11, the 15 days count from the first run that shows the `status`. While the placeholder is unresolved, flag nothing more for that control; resolve it when a newer activity arrives, the attestation shows, or two runs in a row fit another row.
8. When a row 9 placeholder resolves because the attestation shows as `failed_check_accepted_risk`, flag it for review once: the risk is in effect.
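
Rules 7 and 8 can be sketched in the same style. A run that did not read the organization, or on which the control is `not_evaluated` (rule S4), leaves the count unchanged. One choice here is an assumption: the attestation is checked before a newer activity so that the rule 8 review is not lost when both happen on one run. The class and the returned strings are hypothetical.

```python
from dataclasses import dataclass
from typing import Optional


@dataclass
class ControlPlaceholder:
    """Hypothetical record for rows 9, 11, and 15, keyed on the control alone."""
    row: int
    other_row_runs: int = 0  # consecutive runs that fit another row
    resolved: bool = False

    def observe(self, entry: Optional[dict], row: Optional[int],
                newer_activity: bool = False) -> str:
        if self.resolved:
            return "none"
        # An unread or not_evaluated run leaves the count unchanged.
        if entry is None or entry["status"] == "not_evaluated":
            return "skip"
        # Assumption: check the attestation first so the rule 8 flag is kept.
        if entry["attestation"] is not None:
            self.resolved = True
            if self.row == 9 and entry["status"] == "failed_check_accepted_risk":
                return "resolved, flag for review"  # rule 8: the risk is in effect
            return "resolved"
        self.other_row_runs = self.other_row_runs + 1 if row != self.row else 0
        if newer_activity or self.other_row_runs >= 2:
            self.resolved = True
            return "resolved"
        return "hold"  # unresolved: flag nothing more for this control


holder = ControlPlaceholder(row=9)
print(holder.observe({"status": "passed", "attestation": None}, 9))  # hold
print(holder.observe({"status": "failed_check_accepted_risk",
                      "attestation": {"state": "in_force"}}, 1))
# resolved, flag for review
```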

## Worked example

These two runs read the organization in the [response sample](https://platform.claude.com/docs/en/manage-claude/compliance-security-posture/results-reference#response) on the Results reference; run 1 is your first run.

* Run 1, `directory_sync_enabled`. Stored: `attested`, `accepted_risk`, created at `2026-10-20T15:04:00.220114Z`. Response: `failed_check_accepted_risk`, `in_force`, the same `attested_at`. Row 1: Match.
* Run 1, `allowed_invite_domains`. Stored: nothing. Response: `descriptive`, `attestation` `null`. Rule S4: set aside.
* Run 1, `oauth_conditional_access`. Stored: nothing. Response: an `attestation` with `state` `review_due`. Row 10: Look into. On your first run, store a placeholder at once, with no review.
* Run 2, `oauth_conditional_access`. Placeholder: the one from run 1. Response: the same. Row 5: Expected. Act once on `review_due`.
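
The same two runs can be replayed with a sketch that covers only rule S4 and rows 1, 5, and 10, to show how the run 1 placeholder turns row 10 into row 5. The function name and the `no_activity` marker are hypothetical. The example does not give an `attested_at` or `status` for `oauth_conditional_access`, so the code uses an invented time and leaves the status empty.

```python
from datetime import datetime, timezone

SKIPPED = {"descriptive", "not_applicable", "not_evaluated"}
PAIRS = {"attested_completed": "completed",
         "attested_accepted_risk": "accepted_risk",
         "failed_check_accepted_risk": "accepted_risk"}


def partial_row(stored, entry):
    """Hypothetical helper; every stored item in this example is `attested`."""
    if entry["status"] in SKIPPED:
        return "S4"
    att = entry["attestation"]
    if att and (stored is None or stored["created_at"] < att["attested_at"]):
        return 10
    if att and stored["created_at"] == att["attested_at"]:
        state = att["state"] or "in_force"
        if state == "in_force" and PAIRS.get(entry["status"], "") == stored["status"]:
            return 1
        if state in {"review_due", "check_passing", "setting_changed"}:
            return 5
    raise NotImplementedError("row outside this example")


sync_time = datetime(2026, 10, 20, 15, 4, 0, 220114, tzinfo=timezone.utc)
oauth_time = datetime(2026, 1, 1, tzinfo=timezone.utc)  # assumption: invented time
response = {
    "directory_sync_enabled": {"status": "failed_check_accepted_risk",
                               "attestation": {"attested_at": sync_time, "state": "in_force"}},
    "allowed_invite_domains": {"status": "descriptive", "attestation": None},
    "oauth_conditional_access": {"status": None,  # not given; rows 5 and 10 ignore it
                                 "attestation": {"attested_at": oauth_time, "state": "review_due"}},
}
store = {"directory_sync_enabled": {"status": "accepted_risk", "created_at": sync_time}}

run_1 = {c: partial_row(store.get(c), e) for c, e in response.items()}
# First run: build the row 10 placeholder at once and keep it apart from the store.
placeholders = {
    c: {"status": PAIRS.get(response[c]["status"]), "no_activity": True,
        "created_at": response[c]["attestation"]["attested_at"]}
    for c, row in run_1.items() if row == 10
}
run_2 = partial_row(placeholders["oauth_conditional_access"],
                    response["oauth_conditional_access"])
print(list(run_1.values()), run_2)  # [1, 'S4', 10] 5
```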

## What the check cannot find

The daily check cannot find a missing activity when the response leaves out the matching attestation on an automatic control. The response either gives no sign of such an attestation or shows only the `status` `failed`, which looks the same as the status the automatic check gives.

## When an organization stops answering

An organization that has returned a 200 and then returns a 404 on several runs in a row needs a person, once. Ask someone with access to the Security posture page whether the page was turned off for the organization (see [Security posture availability](https://platform.claude.com/docs/en/manage-claude/compliance-security-posture/overview#availability)). If it was not, contact your Anthropic representative: the organization might have been deleted, or your access, Security posture, or the endpoint might have ended for it.

Whatever the cause, resolve the organization’s placeholders and unresolved mismatches with no review. Keep calling the endpoint for the organization, and reopen those placeholders and mismatches if it returns a 200 again.
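
A minimal sketch of this tracking follows. The page does not define "several", so the threshold of three runs is an assumption, as is leaving the count unchanged on a failed call. The class and the returned strings are hypothetical.

```python
from dataclasses import dataclass
from typing import Optional

NOT_FOUND_RUNS = 3  # assumption: your own value for "several runs in a row"


@dataclass
class OrgAvailability:
    """Hypothetical tracker for one organization."""
    ever_ok: bool = False
    streak: int = 0  # consecutive 404 runs since the last 200
    escalated: bool = False

    def observe(self, http_status: Optional[int]) -> str:
        if http_status == 200:
            outcome = "reopen and compare" if self.escalated else "compare"
            self.ever_ok, self.streak, self.escalated = True, 0, False
            return outcome
        # Assumption: a failed call (None or another status) leaves the streak as is.
        if http_status != 404 or not self.ever_ok:
            return "not read"
        self.streak += 1
        if self.streak == NOT_FOUND_RUNS:  # equality makes this fire once per streak
            self.escalated = True
            return "ask a person, resolve with no review"
        return "not read"


org = OrgAvailability()
for code in (200, 404, 404, 404, 404, 200):
    print(code, org.observe(code))
```

An organization that has never returned a 200 never escalates, which matches the 404 you get on every run for an organization that the endpoint does not serve.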