---
title: Detect changes in Security posture
url: https://platform.claude.com/docs/en/manage-claude/compliance-security-posture/detect-changes
description: "Start from sample detection rules for Security posture activities in your SIEM: accepted risks, controls attested as Failed, unexpected editors, bursts of changes, and attestations that end automatically."
---

<Note>
  To enable the Compliance API, see [Set up the Compliance API](https://platform.claude.com/docs/en/manage-claude/compliance-api-access).
</Note>

These sample rules alert on changes in your organization’s [Security posture](https://platform.claude.com/docs/en/manage-claude/compliance-security-posture/overview), using the activities that the Compliance API Activity Feed records. They assume that your security information and event management (SIEM) system stores these activities, as [Send Security posture events to your SIEM](https://platform.claude.com/docs/en/manage-claude/compliance-security-posture/send-events) describes.

## Before you write a rule

Each rule has a plain-language description and a pseudocode query that is not in any particular query language, so translate the query to your SIEM’s syntax.

* Queries use the Activity Feed’s field names, plus `stored_at`, this page’s name for the time you stored an activity. Any other name in a query stands for your own list or alias.
* Before a rule counts activities, deduplicate them by `id`.
* Unless a rule says otherwise, run it over the time since its last completed run. Measure that range by `stored_at`, not `created_at`, because an activity can arrive late. The queries on this page leave that range out.
* Write rules that fire on an activity you stored, never on the absence of one. An activity you have not stored may be late, or the change may be one that [the feed does not record](https://platform.claude.com/docs/en/manage-claude/compliance-security-posture/events-reference#what-the-feed-does-not-record). To compare stored activities with current results, see [Check stored Security posture events against current results](https://platform.claude.com/docs/en/manage-claude/compliance-security-posture/check-events-against-results).
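
The deduplication and time-range steps can be sketched in Python as follows. This is a minimal sketch, assuming that each stored activity is a dictionary with its timestamps already parsed to timezone-aware `datetime` values. The function names and sample activities are hypothetical.

```python
from datetime import datetime, timezone


def select_for_run(stored, last_run_at, now):
    """Hypothetical helper: activities first stored in (last_run_at, now]."""
    # Assumption: each activity is a dict with a timezone-aware stored_at.
    seen = set()
    batch = []
    for activity in sorted(stored, key=lambda a: a["stored_at"]):
        if activity["id"] in seen:
            continue  # A later copy of an id that was already stored.
        seen.add(activity["id"])
        # The range uses stored_at, so a late activity still gets one run.
        if last_run_at < activity["stored_at"] <= now:
            batch.append(activity)
    return batch


def at(hour, minute):
    """Hypothetical helper that builds sample timestamps."""
    return datetime(2025, 1, 1, hour, minute, tzinfo=timezone.utc)


# Hypothetical sample activities, trimmed to the fields used here.
stored = [
    {"id": "a1", "created_at": at(9, 0), "stored_at": at(9, 5)},
    {"id": "a2", "created_at": at(8, 30), "stored_at": at(10, 20)},  # Late.
    {"id": "a1", "created_at": at(9, 0), "stored_at": at(10, 30)},  # Duplicate.
]

batch = select_for_run(stored, last_run_at=at(10, 0), now=at(11, 0))
print([a["id"] for a in batch])  # ['a2']
```

The sketch deduplicates over everything stored and keeps the earliest copy, so a second copy of `a1` does not fire a rule again. A range on `created_at` would have skipped `a2`.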

## Attestation rules

These five rules read [`org_security_control_attestation_updated`](https://platform.claude.com/docs/en/manage-claude/compliance-security-posture/events-reference#attestation-activity) activities.

### A risk was accepted

Alert when someone accepts the risk (`accepted_risk`) of not meeting a security control, so that a second person can review the decision.

```sql
type == "org_security_control_attestation_updated"
AND status == "accepted_risk"
AND actor.type != "system_actor"
```

The rule excludes activities from a `system_actor`, because an automatic change, such as an attestation that ended (`lapsed`), keeps the `status` value but is not an acceptance.
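
To show why the actor check matters, here is a minimal Python sketch of the rule. It assumes that each activity is a dictionary with `actor` nested inside it; the function name and sample activities are hypothetical.

```python
ATTESTATION_TYPE = "org_security_control_attestation_updated"


def is_risk_acceptance(activity):
    """Hypothetical helper: True when a non-automatic actor accepted a risk."""
    # Assumption: actor is a nested dict on each activity.
    return (
        activity["type"] == ATTESTATION_TYPE
        and activity.get("status") == "accepted_risk"
        and activity["actor"]["type"] != "system_actor"
    )


# Hypothetical sample activities that share the same status.
activities = [
    {"id": "a1", "type": ATTESTATION_TYPE, "status": "accepted_risk",
     "actor": {"type": "user_actor", "user_id": "user-1"}},
    {"id": "a2", "type": ATTESTATION_TYPE, "status": "accepted_risk",
     "action": "lapsed", "actor": {"type": "system_actor"}},
]

alerts = [a["id"] for a in activities if is_risk_acceptance(a)]
print(alerts)  # ['a1']
```

A check on `status` alone would also alert on `a2`, which records the end of an acceptance, not a new one.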

### A control was attested as Failed

Alert when someone attests to a control as Failed (`control_failed`), so that your team can follow up on the control.

```sql
type == "org_security_control_attestation_updated"
AND status == "control_failed"
AND actor.type != "system_actor"
```

The rule excludes activities from a `system_actor` for the same reason as [A risk was accepted](https://platform.claude.com/docs/en/manage-claude/compliance-security-posture/detect-changes#a-risk-was-accepted).
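
This rule and the accepted-risk rule differ only in the `status` they match, so one lookup can serve both. The following Python sketch assumes dictionary activities with a nested `actor`; the function name, follow-up labels, and sample activity are hypothetical.

```python
ATTESTATION_TYPE = "org_security_control_attestation_updated"

# Hypothetical follow-up labels, keyed by the status that each rule matches.
FOLLOW_UP = {
    "accepted_risk": "second-person review",
    "control_failed": "control follow-up",
}


def follow_up_for(activity):
    """Hypothetical helper: the follow-up to open, or None for no alert."""
    if activity["type"] != ATTESTATION_TYPE:
        return None
    # Assumption: actor is a nested dict. Automatic changes do not alert.
    if activity["actor"]["type"] == "system_actor":
        return None
    return FOLLOW_UP.get(activity.get("status"))


# Hypothetical sample activity.
failed = {"id": "a1", "type": ATTESTATION_TYPE, "status": "control_failed",
          "actor": {"type": "user_actor", "user_id": "user-1"}}
print(follow_up_for(failed))  # control follow-up
```

`None` means only that neither rule alerts; the activity stays stored for other rules.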

### Someone outside an allowlist changed an attestation

Alert when someone who is not on your list of people who manage attestations records, changes, saves again, or clears an attestation. Keep the `user_id` values of the people on that list (`allowed_user_ids`) in your SIEM.

```sql
type == "org_security_control_attestation_updated"
AND actor.type != "system_actor"
AND NOT (actor.type == "user_actor" AND actor.user_id IN allowed_user_ids)
```

* Any actor other than a listed `user_actor` or a `system_actor` fires the rule.
* Key the list on `actor.user_id`, not `actor.email_address`, which is the address the person had when the activity was recorded ([Correlate with your SIEM](https://platform.claude.com/docs/en/manage-claude/compliance-integration-patterns#correlate-with-your-siem)).
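
One way to express the allowlist check in Python is sketched here, assuming dictionary activities with a nested `actor`. The function names, user IDs, and the `example_other_actor` type are hypothetical.

```python
ATTESTATION_TYPE = "org_security_control_attestation_updated"


def changed_outside_allowlist(activity, allowed_user_ids):
    """Hypothetical helper: True when the allowlist rule fires."""
    if activity["type"] != ATTESTATION_TYPE:
        return False
    actor = activity["actor"]  # Assumption: actor is a nested dict.
    if actor["type"] == "system_actor":
        return False
    # Match on user_id only; the email address is never consulted.
    listed = actor["type"] == "user_actor" and actor.get("user_id") in allowed_user_ids
    return not listed


def sample(actor):
    """Hypothetical helper that builds a sample activity."""
    return {"type": ATTESTATION_TYPE, "actor": actor}


allowed_user_ids = {"user-1"}  # Hypothetical list.
actors = [
    {"type": "user_actor", "user_id": "user-1"},  # Listed.
    {"type": "user_actor", "user_id": "user-2"},  # Not listed.
    {"type": "system_actor"},  # Automatic change.
    {"type": "example_other_actor"},  # Hypothetical actor type.
]

results = [changed_outside_allowlist(sample(a), allowed_user_ids) for a in actors]
print(results)  # [False, True, False, True]
```

Because the check names the actors it allows, an actor type that you have not seen before fires the rule instead of passing silently.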

### One person made many attestation changes

Alert when one person makes more attestation changes in a short time than is usual for your organization. The threshold of 10 and the 1-hour window are examples; choose both from your own activity.

```sql
type == "org_security_control_attestation_updated"
AND actor.type == "user_actor"
| group by organization_uuid, actor.user_id over a sliding 1 hour of created_at
| where count(distinct id) >= 10
```

* Count over every activity that you stored, but alert only for a group that holds an activity stored since the rule’s last run. That way, a late activity joins a burst whose other activities you stored earlier.
* Counting by `created_at` measures the person’s pace, not your ingestion’s.
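
The sliding window can be sketched in Python with two indexes over each person’s activities, sorted by `created_at`. The sketch assumes dictionary activities with timezone-aware timestamps, and it treats a window as new when it holds an activity stored since the last run. The function names and sample data are hypothetical.

```python
from collections import defaultdict
from datetime import datetime, timedelta, timezone

ATTESTATION_TYPE = "org_security_control_attestation_updated"


def find_bursts(stored, last_run_at, threshold=10, window=timedelta(hours=1)):
    """Hypothetical helper: (organization_uuid, user_id) pairs to alert on."""
    # Keep the earliest stored copy of each id.
    unique = {}
    for activity in sorted(stored, key=lambda a: a["stored_at"]):
        unique.setdefault(activity["id"], activity)

    groups = defaultdict(list)
    for activity in unique.values():
        actor = activity["actor"]  # Assumption: actor is a nested dict.
        if activity["type"] == ATTESTATION_TYPE and actor["type"] == "user_actor":
            groups[(activity["organization_uuid"], actor["user_id"])].append(activity)

    bursts = set()
    for key, items in groups.items():
        items.sort(key=lambda a: a["created_at"])
        start = 0
        for end, latest in enumerate(items):
            # Drop activities created more than one window before the latest.
            while latest["created_at"] - items[start]["created_at"] > window:
                start += 1
            span = items[start:end + 1]
            # Assumption: alert only when this window has a newly stored activity.
            if len(span) >= threshold and any(a["stored_at"] > last_run_at for a in span):
                bursts.add(key)
                break
    return bursts


def sample(n, created_at, stored_at):
    """Hypothetical helper that builds a sample activity."""
    return {"id": f"a{n}", "type": ATTESTATION_TYPE, "organization_uuid": "org-1",
            "actor": {"type": "user_actor", "user_id": "user-1"},
            "created_at": created_at, "stored_at": stored_at}


nine = datetime(2025, 1, 1, 9, 0, tzinfo=timezone.utc)
last_run_at = nine + timedelta(hours=2)
# Nine changes, 5 minutes apart, stored before the last run.
early = [sample(n, nine + timedelta(minutes=5 * n), nine + timedelta(minutes=5 * n + 1))
         for n in range(9)]
# A tenth change from the same hour that arrived after the last run.
late = sample(9, nine + timedelta(minutes=45), last_run_at + timedelta(minutes=30))

print(find_bursts(early, last_run_at))  # set()
print(find_bursts(early + [late], last_run_at))  # {('org-1', 'user-1')}
```

The nine earlier changes stay below the threshold until the late activity is stored, and then the burst alerts on that run.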

### An attestation ended automatically

Treat a `lapsed` activity as a prompt to review the control that it names.

```sql
type == "org_security_control_attestation_updated"
AND action == "lapsed"
```

A [`lapsed` activity](https://platform.claude.com/docs/en/manage-claude/compliance-security-posture/events-reference#what-a-lapsed-activity-means) means that the control’s check result or its current value differs from the one the attestation was saved on. It does not mean that an end date (`review_date`) passed. The activity can arrive late.
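
As a minimal Python sketch, a run could turn `lapsed` activities into a list of controls to review. It assumes dictionary activities in which `control` is a string; the function name, control names, and sample activities are hypothetical.

```python
ATTESTATION_TYPE = "org_security_control_attestation_updated"


def controls_to_review(batch):
    """Hypothetical helper: unique (organization_uuid, control) pairs to review."""
    # Assumption: control is a string. review_date plays no part in the rule.
    pairs = {
        (activity["organization_uuid"], activity["control"])
        for activity in batch
        if activity["type"] == ATTESTATION_TYPE and activity.get("action") == "lapsed"
    }
    return sorted(pairs)


# Hypothetical sample activities; only the first one lapsed.
batch = [
    {"id": "a1", "type": ATTESTATION_TYPE, "organization_uuid": "org-1",
     "control": "example_control_a", "action": "lapsed"},
    {"id": "a2", "type": ATTESTATION_TYPE, "organization_uuid": "org-1",
     "control": "example_control_b"},
]

print(controls_to_review(batch))  # [('org-1', 'example_control_a')]
```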

## Keep rules working as values change

New values can appear in any of these fields.

* Identify automatic changes by `actor.type`, not by the value of `actor.service`.
* Do not drop activities whose `control`, `action`, or `status` value a rule does not list; a new `action` value can record an acceptance. See [Security posture events reference](https://platform.claude.com/docs/en/manage-claude/compliance-security-posture/events-reference).
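
One way to follow both points is to flag unlisted values for review instead of filtering them out. This Python sketch assumes dictionary activities with a nested `actor`. Its lists hold only the `action` and `status` values that this page names, plus a hypothetical control; the function names and `example_new_action` are also hypothetical.

```python
# Assumption: partial lists for illustration; fill them from your own rules.
KNOWN_VALUES = {
    "control": {"example_control"},  # Hypothetical control name.
    "action": {"lapsed"},
    "status": {"accepted_risk", "control_failed"},
}


def is_automatic(activity):
    """Hypothetical helper: checks actor.type and ignores actor.service."""
    return activity["actor"]["type"] == "system_actor"


def unlisted_values(activity, known=KNOWN_VALUES):
    """Hypothetical helper: fields whose values no rule lists."""
    return {
        field: activity[field]
        for field, values in known.items()
        if field in activity and activity[field] not in values
    }


# Hypothetical activity: an acceptance recorded with a new action value.
activity = {"id": "a1", "control": "example_control", "action": "example_new_action",
            "status": "accepted_risk", "actor": {"type": "user_actor"}}

print(is_automatic(activity))  # False
print(unlisted_values(activity))  # {'action': 'example_new_action'}
```

A non-empty result is a prompt to review the activity and update your rules; the activity itself stays stored.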

## Test a rule

To see [the allowlist rule](https://platform.claude.com/docs/en/manage-claude/compliance-security-posture/detect-changes#someone-outside-an-allowlist-changed-an-attestation) fire, choose someone who can attest and who is not on your list. Have that person attest to a control that has no attestation and whose result no one relies on, then clear the attestation. Until it is cleared, the attestation can change that control’s result. Both activities can take a while to reach the Activity Feed.
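
To confirm the result, you could look up which of the tester’s stored activities the allowlist rule matches. This Python sketch assumes dictionary activities with a nested `actor`, a string `control`, and timezone-aware timestamps; the function names, IDs, and control name are hypothetical.

```python
from datetime import datetime, timedelta, timezone

ATTESTATION_TYPE = "org_security_control_attestation_updated"


def allowlist_rule_fires(activity, allowed_user_ids):
    """Hypothetical helper that mirrors the allowlist query."""
    actor = activity["actor"]  # Assumption: actor is a nested dict.
    listed = actor["type"] == "user_actor" and actor.get("user_id") in allowed_user_ids
    return (activity["type"] == ATTESTATION_TYPE
            and actor["type"] != "system_actor"
            and not listed)


def fired_for_tester(stored, tester_id, control, started_at, allowed_user_ids):
    """Hypothetical helper: distinct ids from the test that fire the rule."""
    return {
        activity["id"]
        for activity in stored
        if activity["actor"].get("user_id") == tester_id
        and activity.get("control") == control
        and activity["created_at"] >= started_at
        and allowlist_rule_fires(activity, allowed_user_ids)
    }


started_at = datetime(2025, 1, 1, 9, 0, tzinfo=timezone.utc)
# Hypothetical activities: the attestation, then its clearing.
stored = [
    {"id": f"a{n}", "type": ATTESTATION_TYPE, "control": "example_control",
     "actor": {"type": "user_actor", "user_id": "tester"},
     "created_at": started_at + timedelta(minutes=n)}
    for n in (1, 2)
]

fired = fired_for_tester(stored, "tester", "example_control", started_at, {"user-1"})
print(sorted(fired))  # ['a1', 'a2']
```

Fewer than two IDs may mean only that an activity has not arrived yet, so check again later before you change the rule.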

If you store these activities as Open Cybersecurity Schema Framework (OCSF) events, [Map Security posture events to OCSF](https://platform.claude.com/docs/en/manage-claude/compliance-security-posture/ocsf-mapping) maps their fields.