---
title: Map Security posture events to OCSF
url: https://platform.claude.com/docs/en/manage-claude/compliance-security-posture/ocsf-mapping
description: Map each Security posture activity in the Compliance API to its Open Cybersecurity Schema Framework (OCSF) class and attributes before you store it.
---

<Note>
  To enable the Compliance API, see [Set up the Compliance API](https://platform.claude.com/docs/en/manage-claude/compliance-api-access).
</Note>

The [Open Cybersecurity Schema Framework](https://schema.ocsf.io/) (OCSF) is an open schema for security events. Apply the mapping on this page to [Security posture](https://platform.claude.com/docs/en/manage-claude/compliance-security-posture/overview) activities in your own pipeline, after you read them and before you store them. To ingest the activities into your security information and event management (SIEM) system, start at [Send Security posture events to your SIEM](https://platform.claude.com/docs/en/manage-claude/compliance-security-posture/send-events).

## OCSF version

This mapping uses OCSF 1.6.0. If you validate against another version, check the attributes on this page against that version. For example, in OCSF 1.7.0, `metadata.uid` is the identifier of the OCSF event itself, and `metadata.original_event_uid` holds the identifier from the source. OCSF 1.9.0 deprecates `actor.app_name` in favor of `actor.application`.
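
The following minimal sketch shows one way to place the activity identifier according to the target version. The function name `event_identifiers` and the namespace are hypothetical. The sketch covers OCSF 1.6.0 and 1.7.0 and uses a name-based UUID as the identifier for the OCSF event.

```python
import uuid

# Hypothetical namespace for deriving OCSF event identifiers; choose your own.
NAMESPACE = uuid.uuid5(uuid.NAMESPACE_DNS, "example.com")


def event_identifiers(source_id: str, ocsf_version: str) -> dict:
    """Return the identifier attributes to merge into `metadata`."""
    if ocsf_version == "1.7.0":
        # `uid` identifies the OCSF event; the source id moves to its own attribute.
        return {
            "uid": str(uuid.uuid5(NAMESPACE, source_id)),
            "original_event_uid": source_id,
        }
    if ocsf_version == "1.6.0":
        # OCSF 1.6.0, as used on this page: `uid` holds the activity id unchanged.
        return {"uid": source_id}
    raise ValueError(f"Check the attributes against OCSF {ocsf_version}")
```

A name-based UUID yields the same `uid` each time you process the same activity, so reprocessing does not create a second identifier.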

## Attributes for every Security posture activity

Map these fields for every activity:

| Activity field | OCSF attribute | Note |
| ----- | ----- | ----- |
| `id` | `metadata.uid` | Copy unchanged. |
| `type` | `metadata.event_code` | Copy unchanged. |
| `created_at` | `time` | Convert the RFC 3339 string to milliseconds since the Unix epoch and truncate to a whole number. |
| `created_at` | `metadata.original_time` | Copy the string unchanged. |
| None | `metadata.logged_time` | The time at which you stored the activity (`stored_at` on [Detect changes in Security posture](https://platform.claude.com/docs/en/manage-claude/compliance-security-posture/detect-changes#before-you-write-a-rule)), in milliseconds since the Unix epoch. |
| `organization_uuid` | `metadata.tenant_uid` | Copy unchanged. |
| `organization_id` | `unmapped.organization_id` | Copy unchanged. |
| None | `metadata.version` | Constant: `1.6.0`. |
| None | `metadata.product.vendor_name` | Constant: `Anthropic`. |
| None | `metadata.product.name` | Constant: `Compliance API`. |
| None | `type_uid` | Computed: `class_uid * 100 + activity_id`. |
| None | `severity_id` | Constant: `1` (Informational). Set an alert’s priority in the [detection rule](https://platform.claude.com/docs/en/manage-claude/compliance-security-posture/detect-changes) that raises the alert, not in this attribute. |
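
The table above can be sketched as a function that builds the attributes shared by every event. The names `to_epoch_ms`, `base_event`, and `stored_at_ms` are hypothetical. The sketch assumes that the activity is a parsed JSON object, that `created_at` is present with microsecond precision, and that you already know `class_uid` and `activity_id`.

```python
from datetime import datetime, timedelta, timezone

EPOCH = datetime(1970, 1, 1, tzinfo=timezone.utc)


def to_epoch_ms(rfc3339: str) -> int:
    """Convert an RFC 3339 string to whole milliseconds since the Unix epoch."""
    # Python versions before 3.11 do not accept the "Z" suffix.
    parsed = datetime.fromisoformat(rfc3339.replace("Z", "+00:00"))
    # Floor division drops the sub-millisecond part without floating-point error.
    return (parsed - EPOCH) // timedelta(milliseconds=1)


def base_event(activity: dict, class_uid: int, activity_id: int, stored_at_ms: int) -> dict:
    """Build the OCSF attributes that every Security posture event carries."""
    created_at = activity["created_at"]  # Assumption: always present.
    metadata = {
        "version": "1.6.0",
        "uid": activity.get("id"),
        "event_code": activity.get("type"),
        "original_time": created_at,
        "logged_time": stored_at_ms,
        "tenant_uid": activity.get("organization_uuid"),
        "product": {"vendor_name": "Anthropic", "name": "Compliance API"},
    }
    event = {
        "type_uid": class_uid * 100 + activity_id,
        "severity_id": 1,  # Informational on every event.
        "time": to_epoch_ms(created_at),
        # Keep only the metadata attributes that have a value.
        "metadata": {key: value for key, value in metadata.items() if value is not None},
    }
    if activity.get("organization_id") is not None:
        event["unmapped"] = {"organization_id": activity["organization_id"]}
    return event


print(to_epoch_ms("2026-11-12T15:04:32.517208Z"))  # 1794495872517
```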

Put every field that has no OCSF attribute, including fields that your handler does not recognize, in the `unmapped` object under its Activity Feed name. If a field is absent or `null`, leave out its OCSF attribute.
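
One way to apply this rule is to list the fields you map and send everything else to `unmapped`. In this minimal sketch, `collect_unmapped`, the dotted-path notation, and the field `new_field` are hypothetical. It leaves `null` values out of `unmapped`.

```python
def collect_unmapped(obj: dict, mapped: set, prefix: str = "") -> dict:
    """Return every non-null field whose dotted path is not in `mapped`."""
    result = {}
    for name, value in obj.items():
        path = prefix + name
        # Skip null values and fields that already have an OCSF attribute.
        if value is None or path in mapped:
            continue
        if isinstance(value, dict):
            # Recurse so that nested fields keep their original nesting.
            nested = collect_unmapped(value, mapped, path + ".")
            if nested or not value:  # Keep objects that arrived empty.
                result[name] = nested
        else:
            result[name] = value
    return result


activity = {
    "id": "activity_01Kp5RvNd8Wc3TgMy6BxQf4Z",
    "organization_id": "org_01JuY4bkwkH1x4PodBJaWmh2",
    "previous_status": None,
    "actor": {"type": "user_actor", "user_id": "user_01TuVwXyZaBcDeFgH2JkLmN4"},
    "new_field": 7,  # Hypothetical field that the handler does not recognize.
}
unmapped = collect_unmapped(activity, {"id", "actor.user_id"})
```

Because the function excludes known fields instead of selecting expected ones, a field that your handler has never seen still reaches the stored event.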

Map the `actor` object:

| Activity field | OCSF attribute | Note |
| ----- | ----- | ----- |
| None | `metadata.profiles` | Add `host`, the OCSF profile (an optional attribute set) that carries `actor`. |
| `actor.type` | `unmapped.actor.type` | Copy unchanged. |
| `actor.user_id` | `actor.user.uid` | `user_actor` only. |
| `actor.email_address` | `actor.user.email_addr` | `user_actor` only. |
| `actor.ip_address` | `src_endpoint.ip` | `user_actor` only. |
| `actor.user_agent` | `http_request.user_agent` | `user_actor` only. |
| `actor.service` | `actor.app_name` | `system_actor` only. |
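
The `actor` mapping can be expressed as a lookup table keyed by actor type. In this minimal sketch, `ACTOR_FIELDS` and `apply_actor` are hypothetical names, and the sketch assumes that any actor field without a target attribute belongs under `unmapped.actor`, next to `unmapped.actor.type`.

```python
# Target OCSF attribute path for each actor field, per actor type.
ACTOR_FIELDS = {
    "user_actor": {
        "user_id": ("actor", "user", "uid"),
        "email_address": ("actor", "user", "email_addr"),
        "ip_address": ("src_endpoint", "ip"),
        "user_agent": ("http_request", "user_agent"),
    },
    "system_actor": {
        "service": ("actor", "app_name"),
    },
}


def apply_actor(event: dict, actor: dict) -> dict:
    """Copy the activity's actor fields into `event` and return it."""
    # The `host` profile carries the `actor` attribute; add it only once.
    profiles = event.setdefault("metadata", {}).setdefault("profiles", [])
    if "host" not in profiles:
        profiles.append("host")

    targets = ACTOR_FIELDS.get(actor.get("type"), {})
    for name, value in actor.items():
        if value is None:
            continue  # Leave out attributes for null fields.
        # Assumption: `type` and any field with no target go to `unmapped.actor`.
        path = targets.get(name, ("unmapped", "actor", name))
        node = event
        for key in path[:-1]:
            node = node.setdefault(key, {})
        node[path[-1]] = value
    return event
```

An actor type that is not in the lookup table has no targets, so all of its fields land in `unmapped.actor`.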

## Attestation activities: Entity Management

Map an [`org_security_control_attestation_updated`](https://platform.claude.com/docs/en/manage-claude/compliance-security-posture/events-reference#attestation-activity) activity to the OCSF Entity Management class (3004). Entity Management events report an operation on a managed entity, here the organization’s attestation for a security control.

| Activity field | OCSF attribute | Note |
| ----- | ----- | ----- |
| None | `class_uid` | Constant: `3004` (Entity Management). |
| None | `category_uid` | Constant: `3` (Identity & Access Management). |
| `action` | `activity_id` | From the table of `action` values that follows. |
| `action` | `unmapped.action` | Copy unchanged, because two `action` values share one `activity_id`. |
| None | `entity.type_id` | Constant: `99` (Other). |
| None | `entity.type` | Constant: `Security control attestation`. |
| `control` | `entity.uid` | Copy unchanged. |
| `status` | `entity.data.status` | Copy unchanged: the attestation’s value. |
| `review_date` | `entity.data.review_date` | Copy unchanged: the attestation’s end date. |
| `previous_status` | `unmapped.previous_status` | Copy unchanged: the attestation’s value before the change. |

Do not map `status` to `status_id` or to any pass or fail value: an attestation is a person’s statement about a control, not the result of a check.

| `action` | `activity_id` | `type_uid` |
| ----- | ----- | ----- |
| `attested` | `1` (Create) | `300401` |
| `changed` | `3` (Update) | `300403` |
| `renewed` | `3` (Update) | `300403` |
| `cleared` | `4` (Delete) | `300404` |
| `lapsed` | `11` (Deactivate) | `300411` |
| Any other value | `99` (Other) | `300499` |

For `99` (Other), set `activity_name` to the `action` value.
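
The two tables in this section can be sketched as one function that returns the attestation-specific attributes. The name `map_attestation` is hypothetical, and the sketch assumes that `action` is always present on the activity.

```python
CLASS_UID = 3004  # Entity Management
OTHER = 99

ACTIVITY_IDS = {
    "attested": 1,  # Create
    "changed": 3,   # Update
    "renewed": 3,   # Update
    "cleared": 4,   # Delete
    "lapsed": 11,   # Deactivate
}


def map_attestation(activity: dict) -> dict:
    """Return the Entity Management attributes for an attestation activity."""
    action = activity["action"]  # Assumption: always present.
    activity_id = ACTIVITY_IDS.get(action, OTHER)

    entity = {"type_id": OTHER, "type": "Security control attestation"}
    if activity.get("control") is not None:
        entity["uid"] = activity["control"]
    # `status` stays in entity.data; it never becomes `status_id`.
    data = {
        name: activity[name]
        for name in ("status", "review_date")
        if activity.get(name) is not None
    }
    if data:
        entity["data"] = data

    # Keep `action`, because `changed` and `renewed` share one activity_id.
    unmapped = {"action": action}
    if activity.get("previous_status") is not None:
        unmapped["previous_status"] = activity["previous_status"]

    event = {
        "class_uid": CLASS_UID,
        "category_uid": 3,  # Identity & Access Management
        "activity_id": activity_id,
        "type_uid": CLASS_UID * 100 + activity_id,
        "entity": entity,
        "unmapped": unmapped,
    }
    if activity_id == OTHER:
        event["activity_name"] = action
    return event
```

Falling back to `99` (Other) lets the function accept an `action` value that is not in the table instead of raising an error.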

An `attested` activity maps to an event like this one, with sample values:

```json
{
  "class_uid": 3004,
  "category_uid": 3,
  "activity_id": 1,
  "type_uid": 300401,
  "severity_id": 1,
  "time": 1794495872517,
  "metadata": {
    "version": "1.6.0",
    "profiles": ["host"],
    "uid": "activity_01Kp5RvNd8Wc3TgMy6BxQf4Z",
    "event_code": "org_security_control_attestation_updated",
    "original_time": "2026-11-12T15:04:32.517208Z",
    "logged_time": 1794495910000,
    "tenant_uid": "91012d09-e48b-438e-a489-1bebfd8fa6f9",
    "product": { "vendor_name": "Anthropic", "name": "Compliance API" }
  },
  "actor": {
    "user": {
      "uid": "user_01TuVwXyZaBcDeFgH2JkLmN4",
      "email_addr": "admin@example.com"
    }
  },
  "src_endpoint": { "ip": "192.0.2.34" },
  "http_request": { "user_agent": "ExampleBrowser/1.0" },
  "entity": {
    "type_id": 99,
    "type": "Security control attestation",
    "uid": "mdm_chat_required_organization",
    "data": { "status": "completed" }
  },
  "unmapped": {
    "action": "attested",
    "actor": { "type": "user_actor" },
    "organization_id": "org_01JuY4bkwkH1x4PodBJaWmh2"
  }
}
```