---
title: Refused saves on the Security posture page
url: https://platform.claude.com/docs/en/manage-claude/compliance-security-posture/refused-saves
description: Learn why the Security posture page refuses to save an attestation and what to do first for each message.
---

Use this page when the Security posture page in claude.ai shows a message about an attestation’s comment. The following sections list each message, explain why the page refuses the save, and tell you what to do first.

## Find your message

The two messages in the table look alike. The wording or language that claude.ai displays can differ from the quotations on this page. Tell the messages apart by what they say and by when they appear.

| The message says | When you see it | What to do first |
| ----- | ----- | ----- |
| “This control’s attestation has a comment that this page no longer shows for your organization” (see [If your organization cannot see the comment](https://platform.claude.com/docs/en/manage-claude/compliance-security-posture/refused-saves#if-your-organization-cannot-see-the-comment)) | Only after you click **Attest** in the dialog box. Nothing appears on the attestation before that. | Contact your Anthropic account team. Do not try the save again or ask another member to. Do not clear the attestation first. |
| “This attestation may have a comment that couldn’t be loaded.” (see [If a comment could not be loaded](https://platform.claude.com/docs/en/manage-claude/compliance-security-posture/refused-saves#if-a-comment-could-not-be-loaded)) | On the attestation and in the dialog box, where you cannot click **Attest**. | Reload the page and try again. Do not clear the attestation. |

The attestation’s end date does not move while you wait for an answer from your account team (see [After a refused save](https://platform.claude.com/docs/en/manage-claude/compliance-security-posture/refused-saves#after-a-refused-save)). If the end date arrives, the attestation ends, and Anthropic continues to store the attestation and its comment.

For an accepted risk on an automatic control or an information-only control, these messages say “accepted risk” in place of “attestation” and “reason” in place of “comment.”

The page can also refuse a save for other causes and with other messages. These sections do not cover them.
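The choice between the messages can be written as a short decision rule that uses both the wording and the timing. This is a minimal sketch for illustration, not part of claude.ai or the Compliance API. The function and parameter names are hypothetical, and the sketch assumes the English wording quoted in the table.

```python
from typing import Optional

CONTACT = "Contact your Anthropic account team."
RELOAD = "Reload the page and try again."


def normalize(text: str) -> str:
    """Map the accepted-risk wording onto the attestation wording."""
    # Lowercase the text and straighten curly apostrophes before matching.
    text = text.lower().replace("\u2019", "'")
    return text.replace("accepted risk", "attestation").replace("reason", "comment")


def first_step(text: str, shown_before_attest: bool) -> Optional[str]:
    """Hypothetical helper: return what to do first, or None if unrecognized."""
    # Assumption: the message uses the English phrases quoted in the table.
    words = normalize(text)
    if "comment that this page no longer shows" in words and not shown_before_attest:
        return CONTACT  # Appears only after you click Attest.
    if "comment that couldn't be loaded" in words and shown_before_attest:
        return RELOAD  # Appears on the attestation and in the dialog box.
    return None  # Another cause, another wording, or another language.
```

The function returns `None` when the wording or the timing does not match, because the page can refuse a save for causes that these sections do not cover.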

For attestations, comments, and end dates, see [Security posture in the Compliance API](https://platform.claude.com/docs/en/manage-claude/compliance-security-posture/overview).

## After a refused save

The page refuses these saves on purpose because saving might delete a comment that is hidden from you. The refusal is the same whether you select another value or renew with the same value.

The following is true for both messages:

* A refused save leaves the attestation as it was.
* The [Activity Feed](https://platform.claude.com/docs/en/manage-claude/compliance-activity-feed) records no activity for the refused save.
* If the attestation has an end date, a refused renewal does not move that date, so the attestation ends when that date arrives. See [What ends an attestation](https://platform.claude.com/docs/en/manage-claude/compliance-security-posture/overview#what-ends-an-attestation).
* Reaching the end date does not end the refusal.
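A small model shows why a refused renewal does not keep an attestation in effect. It is a sketch of the behavior in the preceding list, not the implementation. All names and dates are hypothetical.

```python
from dataclasses import dataclass, replace
from datetime import date
from typing import Optional


@dataclass(frozen=True)
class Attestation:
    """Hypothetical record with only the fields this sketch needs."""
    value: str
    end_date: Optional[date]


def save(current: Attestation, value: str, end_date: Optional[date],
         refused: bool) -> Attestation:
    if refused:
        # The attestation stays as it was.
        return current
    return replace(current, value=value, end_date=end_date)


def has_ended(attestation: Attestation, today: date) -> bool:
    # The attestation ends when its end date arrives.
    return attestation.end_date is not None and today >= attestation.end_date


before = Attestation("Accepted risk", date(2030, 6, 1))
# A renewal with the same value and a later end date is refused.
after = save(before, "Accepted risk", date(2031, 6, 1), refused=True)
print(has_ended(after, date(2030, 6, 1)))  # True: the original date still applies
```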

## If your organization cannot see the comment

Contact your Anthropic account team. The message itself asks you to do this before you clear the attestation.

Some organizations [cannot save comments](https://platform.claude.com/docs/en/manage-claude/compliance-security-posture/attestation-retention#if-your-organization-cannot-save-comments) because of their data-handling settings. A comment saved before those settings applied stays stored with its attestation, but the page hides it.

Do not try the save again, and do not ask another member to try it:

* The page can refuse the save again. A reload does not end the refusal, and the refusal can apply to every member who can attest, an Owner included.
* In some cases, the page does not refuse the save. Saving the attestation again can then delete the comment without showing it to you first.

Nobody in your organization can read the comment on the page, in the report that you download from it, or through the Compliance API.

<Warning>
  Clearing the attestation deletes the hidden comment and ends the attestation if it is still in effect. The deletion cannot be undone.
</Warning>

Clearing the attestation ends the refusal, but at the costs described in the preceding warning. See [Before you clear an attestation](https://platform.claude.com/docs/en/manage-claude/compliance-security-posture/refused-saves#before-you-clear-an-attestation).

## If a comment could not be loaded

Reload the page and try again.

<Warning>
  Do not clear the attestation. Clearing might not end the message, which can still appear on every attestation afterward. Clearing also deletes any comment on the attestation, and the deletion cannot be undone.
</Warning>

The message appears on every attestation, whether or not the attestation has a comment. It does not depend on your role, so an Owner might get the message too.

The message has more than one cause:

* The page could not load the comments for you. A reload can end the message. Another member might load the page without it.
* The page cannot load one stored comment. The page loads all of your organization’s comments together, so every member gets the message. A reload might not end it. The page does not indicate which comment it cannot load.

If the message stays after a reload, do not clear the attestation. Contact your Anthropic account team. To help tell the causes apart, ask another member who can attest whether they get the message too.
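Asking another member helps because the two causes reach different sets of members. A minimal sketch, assuming that the comments load all together or not at all, shows the difference. The function, parameter, and member names are hypothetical.

```python
from typing import Dict, List


def shows_message(load_succeeds: bool, comments_loadable: List[bool]) -> bool:
    """Return True if this member gets the message on every attestation."""
    # Assumption: loading is all or nothing, so one comment that cannot be
    # loaded fails the whole load.
    return not (load_succeeds and all(comments_loadable))


def members_with_message(loads: Dict[str, bool],
                         comments_loadable: List[bool]) -> List[str]:
    """List the members who get the message, in the order given."""
    return [member for member, ok in loads.items()
            if shows_message(ok, comments_loadable)]


# First cause: the load fails for one member only.
only_you = members_with_message({"you": False, "colleague": True}, [True, True])
print(only_you)  # ['you']

# Second cause: one stored comment cannot be loaded.
everyone = members_with_message({"you": True, "colleague": True}, [True, False])
print(everyone)  # ['you', 'colleague']
```

If the other member does not get the message, the first cause is more likely. If both of you get it, the check is not conclusive, because the load could have failed for each of you separately.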

For the other costs of clearing, see [Before you clear an attestation](https://platform.claude.com/docs/en/manage-claude/compliance-security-posture/refused-saves#before-you-clear-an-attestation).

## Before you clear an attestation

<Warning>
  Clearing an attestation deletes its comment, including a comment that you cannot see. This cannot be undone.
</Warning>

Clearing also ends an attestation that is still in effect. Afterward, the page does not always offer a way to attest on the control again.

A member who can attest on the page can clear an attestation. For the roles, see the table in [Roles for the Security posture page](https://platform.claude.com/docs/en/manage-claude/compliance-security-posture/roles#how-it-works).

In the control’s details, **Clear attestation** is in the actions menu at the end of the attestation’s line. Some attestations have a button with a trash icon in place of the menu, for example, an ended attestation on an automatic control or an information-only control.

The page asks you to confirm. Except in the case described after this list, the confirmation depends on the message that you got:

* If your organization cannot see the comment, the confirmation does not mention the comment.
* If a comment could not be loaded, the confirmation adds “Clearing also deletes any comment that couldn’t be loaded.” For an accepted risk on an automatic control or an information-only control, it says “reason” in place of “comment.”

One case is different. It applies when all of the following are true:

* The attestation is on an automatic control.
* The attestation has the value Accepted risk or Failed.
* A note on the attestation says that the attestation is not in effect because the control’s check passes.

In this case, the confirmation does not depend on the message that you got. It says that any comment saved with the attestation will be deleted and that clearing cannot be undone. It does not add the sentence about a comment that could not be loaded. For an accepted risk, it says “reason” in place of “comment.”
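The confirmation rules can be sketched as one function that checks the different case first. The function, parameter names, and string labels are hypothetical. The text returned for the different case is a paraphrase, not the wording that the page displays.

```python
from typing import Optional


def comment_notice(message: str, value: str, control: str,
                   check_passes_note: bool) -> Optional[str]:
    """Return what the confirmation says about the comment, or None.

    Hypothetical labels: message is "hidden" or "not_loaded", and control is
    "automatic", "information-only", or any other label.
    """
    uses_reason = value == "Accepted risk" and control in ("automatic", "information-only")
    noun = "reason" if uses_reason else "comment"

    # The different case comes first because it ignores the message.
    if control == "automatic" and value in ("Accepted risk", "Failed") and check_passes_note:
        # Paraphrase, not the displayed wording.
        return f"Any saved {noun} will be deleted. Clearing cannot be undone."

    if message == "not_loaded":
        return f"Clearing also deletes any {noun} that couldn\u2019t be loaded."

    # The comment is hidden, and the confirmation does not mention it.
    return None
```

A result of `None` does not mean that clearing is safe. It means only that the confirmation says nothing about the comment that clearing deletes.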

The Activity Feed records the clear. The activity does not indicate that the clear deleted a comment.
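A short sketch shows what this means for a later review of the feed. The record and the entry shape are hypothetical and do not match the Activity Feed schema. The sketch assumes only that the entry carries no information about the comment.

```python
from dataclasses import dataclass
from typing import Dict, List, Optional


@dataclass
class Attestation:
    """Hypothetical record with only the fields this sketch needs."""
    in_effect: bool
    comment: Optional[str]


def clear(attestation: Attestation, feed: List[Dict[str, str]]) -> None:
    attestation.in_effect = False  # Ends an attestation that is still in effect.
    attestation.comment = None     # Deletes the comment, visible or hidden.
    # Hypothetical entry shape: it says nothing about the comment.
    feed.append({"action": "cleared"})


feed: List[Dict[str, str]] = []
with_comment = Attestation(in_effect=True, comment="hidden comment")
without_comment = Attestation(in_effect=True, comment=None)
clear(with_comment, feed)
clear(without_comment, feed)
print(feed[0] == feed[1])  # True
```

In this model the two entries are equal, so the feed alone cannot tell you which clear deleted a comment.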