---
title: Roles for the Security posture page
url: https://platform.claude.com/docs/en/manage-claude/compliance-security-posture/roles
description: Learn what each role lets a member do on the Security posture page and who can read, change, and delete its comments.
---

To let a member of your organization attest on the Security posture page in claude.ai without making that member an Owner, use a custom role.

A member’s role determines whether the member can see the page, attest on it, clear an attestation, or turn the page off and on. For a member who can see the page, the role does not change which comments the page displays. For controls, attestations, comments, and end dates, see [Security posture in the Compliance API](https://platform.claude.com/docs/en/manage-claude/compliance-security-posture/overview).

Use the table in [How it works](https://platform.claude.com/docs/en/manage-claude/compliance-security-posture/roles#how-it-works) to choose a role for a member. A role gives access to the page only if Security posture is available to your organization. See [Security posture availability](https://platform.claude.com/docs/en/manage-claude/compliance-security-posture/overview#availability).

In claude.ai, the [Security posture](https://claude.ai/admin-settings/security-center) item under **Organization settings** opens a page headed **Security Center**.

## How it works

What a member can do on the page depends on where the member’s access comes from. For example, you can let a member attest on the page without letting that member turn the page off.

You set up custom roles and assign them to groups on the [Roles settings](https://claude.ai/admin-settings/roles) page under **Organization settings** in claude.ai. If the **Admin permissions** tab for custom roles has a **Security posture** row, that row can give a custom role access to the page.

A custom role gives access to the page only to a member whose role type on the Members page is **Custom**. Custom roles give no access to a member with another role type, such as **User** or **Admin**.

The **Security posture** row is not available in organizations on a [HIPAA-ready Enterprise plan](https://support.claude.com/en/articles/13296973-hipaa-ready-enterprise-plans).

The following names come from the **Admin permissions** tab:

* **Owner access** is a row on the tab.
* **Can view** and **Can manage** are settings in the tab’s **Security posture** row.
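
The rules for custom roles can be sketched in code. This minimal sketch shows which sources of access a member’s custom roles contribute. The names `CustomRole`, `custom_role_grants`, and `row_available` are hypothetical and are not part of any API.

```python
from dataclasses import dataclass
from typing import Iterable, Optional, Set


@dataclass(frozen=True)
class CustomRole:
    """Hypothetical model of a custom role's Admin permissions tab."""

    name: str
    owner_access: bool = False
    security_posture: Optional[str] = None  # "Can view", "Can manage", or None


def custom_role_grants(
    role_type: str, roles: Iterable[CustomRole], row_available: bool
) -> Set[str]:
    """Hypothetical helper: return the sources of access that custom roles give."""
    # Custom roles count only when the member's role type is Custom.
    if role_type != "Custom":
        return set()
    grants = set()
    for role in roles:
        if role.owner_access:
            grants.add("Owner access")
        # row_available is False when the Security posture row is missing,
        # for example on a HIPAA-ready Enterprise plan.
        if row_available and role.security_posture:
            grants.add(role.security_posture)
    return grants


auditor = CustomRole("Auditor", security_posture="Can view")  # hypothetical role
print(custom_role_grants("Custom", [auditor], row_available=True))  # {'Can view'}
print(custom_role_grants("Admin", [auditor], row_available=True))  # set()
```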

For each source of access, the following table shows whether the member can see the page, attest on it, clear an attestation, and turn the page off and on. If more than one row fits a member, the first of those rows applies.

| Access comes from | See | Attest | Clear | Turn off and on |
| ----- | ----- | ----- | ----- | ----- |
| **Owner**, **Primary owner**, or a custom role with **Owner access** | Yes | Yes | Yes | Yes |
| **Can manage** | Yes | Yes | Yes | No |
| **Can view** | Yes | No | No | No |

Whichever role gives a member access, the member must hold that role in your organization, not in its [parent organization](https://platform.claude.com/docs/en/manage-claude/compliance-api#how-the-compliance-api-works).

A member who fits no row in the table cannot see the page.

If custom roles have no **Security posture** row, only these roles give access to the page: **Owner**, **Primary owner**, and custom roles with **Owner access**.
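
The table and the rules that follow it amount to a first-match lookup. This minimal sketch assumes that each source of access is recorded as a pair of the source and the organization that the member holds it in. The names `Access`, `resolve_access`, `row_available`, and the organization IDs are hypothetical.

```python
from typing import Iterable, NamedTuple, Tuple


class Access(NamedTuple):
    """Hypothetical record with one field per column of the table."""

    see: bool
    attest: bool
    clear: bool
    turn_off_and_on: bool


# Rows in table order, because the first row that fits applies.
ACCESS_TABLE = [
    ({"Owner", "Primary owner", "Owner access"}, Access(True, True, True, True)),
    ({"Can manage"}, Access(True, True, True, False)),
    ({"Can view"}, Access(True, False, False, False)),
]
NO_ACCESS = Access(False, False, False, False)


def resolve_access(
    grants: Iterable[Tuple[str, str]], org_id: str, row_available: bool = True
) -> Access:
    """Hypothetical helper: grants holds (source, organization) pairs."""
    # Keep only what the member holds in this organization, not in its parent.
    held = {source for source, org in grants if org == org_id}
    # Without the Security posture row, its two settings give no access.
    if not row_available:
        held -= {"Can view", "Can manage"}
    for sources, access in ACCESS_TABLE:
        if held & sources:
            return access
    return NO_ACCESS


# Hypothetical member: Owner of the parent, with two row settings in "org".
member = [("Owner", "parent-org"), ("Can view", "org"), ("Can manage", "org")]
print(resolve_access(member, "org"))
# Access(see=True, attest=True, clear=True, turn_off_and_on=False)
```

In this example, **Can manage** applies because its row comes before **Can view**, and the **Owner** role in the parent organization is ignored.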

The Compliance API does not check any member’s access to the page when it answers a call. See [Security posture in the Compliance API](https://platform.claude.com/docs/en/manage-claude/compliance-security-posture/overview).

## Turning the page off and on

<Warning>
  After you turn the page off, the Compliance API’s Security posture endpoint returns 404 for your organization until the page is turned back on. See [Security posture availability](https://platform.claude.com/docs/en/manage-claude/compliance-security-posture/overview#availability).
</Warning>
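
An integration that calls the endpoint might handle this 404 separately from a successful response. This minimal sketch assumes that a successful call returns status 200 with a JSON body. The function `read_security_posture` and its `fetch` argument, which stands in for your own HTTP call, are hypothetical.

```python
import json
from typing import Any, Callable, Optional, Tuple


def read_security_posture(fetch: Callable[[], Tuple[int, str]]) -> Optional[Any]:
    """Hypothetical helper: fetch() returns (HTTP status, response body)."""
    status, body = fetch()
    if status == 404:
        # The page might be turned off. Return None so that callers do not
        # mistake this response for an empty set of results.
        return None
    if status != 200:
        raise RuntimeError(f"Unexpected status: {status}")
    # Assumption: a successful response has a JSON body.
    return json.loads(body)


# A stub stands in for the HTTP call while the page is turned off.
print(read_security_posture(lambda: (404, "")))  # None
```

The sketch does not treat a 404 as proof that the page is turned off, because a 404 can have other causes, such as a mistyped URL.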

To turn the page off, select **Turn off Security Center** in the actions menu at the end of the page’s header row.

While the page is turned off, every member who can see the page sees **Security Center is off** and no results. What else a member sees depends on the member’s access:

* A member who can turn the page off and on also sees a **Turn on** button.
* A member whose only access to the page comes from the **Security posture** row does not see a **Turn on** button. Instead, a notice tells that member to ask an organization owner to turn the page on.

Although the notice names an organization owner, a Primary owner or a member whose custom role has **Owner access** can also turn the page on.
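
What each member sees while the page is turned off can be sketched as a function of the member’s sources of access. This minimal sketch assumes that a member who gets the **Turn on** button does not also get the notice. The function `off_state_view` and the keys that it returns are hypothetical.

```python
from typing import Dict, Optional, Set, Union

CAN_TURN_ON = {"Owner", "Primary owner", "Owner access"}
ROW_SETTINGS = {"Can view", "Can manage"}


def off_state_view(sources: Set[str]) -> Optional[Dict[str, Union[str, bool]]]:
    """Hypothetical helper: describe the turned-off page for one member."""
    can_turn_on = bool(sources & CAN_TURN_ON)
    if not can_turn_on and not sources & ROW_SETTINGS:
        return None  # The member cannot see the page at all.
    return {
        "message": "Security Center is off",
        "turn_on_button": can_turn_on,
        # Assumption: only members without the button get the notice.
        "ask_owner_notice": not can_turn_on,
    }


print(off_state_view({"Can manage"})["turn_on_button"])  # False
print(off_state_view({"Owner access"})["turn_on_button"])  # True
```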

## Who can read, change, and delete comments

A member with **Can view** or **Can manage** sees every comment that the page displays to an Owner, including:

* Comments that other members saved
* Any comment saved before the member got access to the page
* What the page calls “reasons”: comments on an accepted risk for an automatic control or an information-only control

Giving a member **Can view** or **Can manage** therefore gives that member access to all of these comments.

A member with **Can manage** can also replace and delete comments, including comments that other members saved. See [Attestation retention and encryption](https://platform.claude.com/docs/en/manage-claude/compliance-security-posture/attestation-retention).

<Warning>
  Clearing an attestation deletes its comment, no matter who clears it. The deletion cannot be undone. For the other consequences of clearing an attestation, see [Before you clear an attestation](https://platform.claude.com/docs/en/manage-claude/compliance-security-posture/refused-saves#before-you-clear-an-attestation).
</Warning>
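
These comment rules depend on a member’s access, not on who saved the comment. This minimal in-memory sketch shows that. The class, function names, attestation name, and member name are hypothetical.

```python
from dataclasses import dataclass
from typing import Dict, List

# The access that can clear an attestation, as in the table in How it works.
CAN_CLEAR = {"Owner", "Primary owner", "Owner access", "Can manage"}
CAN_READ = CAN_CLEAR | {"Can view"}


@dataclass
class Attestation:
    """Hypothetical record of one attestation and its comment."""

    saved_by: str
    comment: str


def visible_comments(page: Dict[str, Attestation], access: str) -> List[str]:
    # Every member who can see the page sees the same comments.
    return [a.comment for a in page.values()] if access in CAN_READ else []


def clear_attestation(page: Dict[str, Attestation], attestation: str, access: str) -> None:
    # The check ignores saved_by, so another member's comment can be deleted.
    if access not in CAN_CLEAR:
        raise PermissionError("Cannot clear attestations")
    del page[attestation]  # The comment is deleted with it, and this cannot be undone.


page = {"attestation-1": Attestation("member-a", "Reviewed")}  # hypothetical data
print(visible_comments(page, "Can view"))  # ['Reviewed']
clear_attestation(page, "attestation-1", "Can manage")
print(visible_comments(page, "Owner"))  # []
```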

The page can refuse to save an attestation because of its comment. A member’s role does not affect these refusals, so they also apply to an Owner. See [Refused saves on the Security posture page](https://platform.claude.com/docs/en/manage-claude/compliance-security-posture/refused-saves).
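
One way to picture this is as two independent checks: one on the member’s access and one on the comments. In this minimal sketch, `can_save` and `comment_refused` are hypothetical, and the sample refusal rule covers only one of the page’s refusals: a comment that could not be loaded.

```python
from typing import Callable

CAN_ATTEST = {"Owner", "Primary owner", "Owner access", "Can manage"}


def can_save(access: str, comment_state: str, comment_refused: Callable[[str], bool]) -> bool:
    """Hypothetical helper: comment_refused sees only comment_state, never the role."""
    return access in CAN_ATTEST and not comment_refused(comment_state)


def load_failure_rule(comment_state: str) -> bool:
    # Covers only the refusal for a comment that could not be loaded.
    return comment_state == "could not be loaded"


print(can_save("Owner", "could not be loaded", load_failure_rule))  # False
print(can_save("Can manage", "loaded", load_failure_rule))  # True
```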