---
title: Security posture events reference
url: https://platform.claude.com/docs/en/manage-claude/compliance-security-posture/events-reference
description: "Look up the Activity Feed activities that record attestation changes on the Security posture page: their fields and values, an example, and what the feed does not record."
---

<Note>
  To enable the Compliance API, see [Set up the Compliance API](https://platform.claude.com/docs/en/manage-claude/compliance-api-access).
</Note>

The [Activity Feed](https://platform.claude.com/docs/en/manage-claude/compliance-activity-feed) records changes to attestations on the [Security posture](https://platform.claude.com/docs/en/manage-claude/compliance-security-posture/overview) page. This page describes those activities. To ingest them into a security information and event management (SIEM) system, start at [Send Security posture events to your SIEM](https://platform.claude.com/docs/en/manage-claude/compliance-security-posture/send-events).

When you process an activity, pass through any value that this page does not list for `control`, `action`, or another field; ignore unexpected fields; and treat a missing key and a `null` value the same way. [Understand the Activity object](https://platform.claude.com/docs/en/manage-claude/compliance-activity-feed#understand-the-activity-object) covers the standard fields and unknown types.
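These handling rules can be sketched as a small reader. This minimal example assumes that each activity is already decoded from JSON into a dictionary; the `read_attestation` helper is hypothetical and not part of any SDK.

```python
from typing import Any, Dict, Optional

ATTESTATION_TYPE = "org_security_control_attestation_updated"

# The type-specific fields that this page documents.
ATTESTATION_FIELDS = ("control", "action", "status", "previous_status", "review_date")


# Hypothetical helper, for illustration only.
def read_attestation(activity: Dict[str, Any]) -> Optional[Dict[str, Any]]:
    """Return the documented fields, or None for any other activity type."""
    if activity.get("type") != ATTESTATION_TYPE:
        return None
    # dict.get returns None for both a missing key and a JSON null.
    # Values are copied without validation, so unlisted values pass through.
    # Keys outside ATTESTATION_FIELDS are ignored.
    return {name: activity.get(name) for name in ATTESTATION_FIELDS}
```

Because the sketch has no allowlist of values, a new `action` or `control` value reaches your SIEM unchanged instead of causing a parse error.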

You need a Compliance Access Key that covers the organization, with the `read:compliance_activities` or `read:org_audit` scope.

## Attestation activity

An `org_security_control_attestation_updated` activity records that someone created, changed, saved again, or cleared the organization’s attestation for a security control, or that the attestation ended automatically. For a person’s change, `created_at` is the time of the change and `actor` is a `user_actor`. For an automatic change, such as `lapsed`, `created_at` is the time at which the change was recorded, which can be later than the change itself, and `actor` is a `system_actor`.
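One way to apply this distinction is to tag each activity with who made the change and whether `created_at` marks the moment of the change. In this sketch, the `describe_source` helper and its output keys are hypothetical.

```python
from typing import Any, Dict


# Hypothetical helper; "source" and "time_is_exact" are illustrative key names.
def describe_source(activity: Dict[str, Any]) -> Dict[str, Any]:
    """Classify the actor and say how to read created_at."""
    # "or {}" covers both a missing actor and a null one.
    actor_type = (activity.get("actor") or {}).get("type")
    if actor_type == "user_actor":
        # created_at is the time of the person's change.
        return {"source": "person", "time_is_exact": True}
    if actor_type == "system_actor":
        # created_at is the recording time, which can be later than the change.
        return {"source": "automatic", "time_is_exact": False}
    # Pass an unlisted actor type through without guessing about the timestamp.
    return {"source": actor_type, "time_is_exact": None}
```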

### Fields

This type adds the following fields, where `status` is the attestation’s value and `review_date` is its end date.

| Field | Type | Description |
| ----- | ----- | ----- |
| `control` | string | The identifier of the security control that the attestation applies to, for example, `oauth_conditional_access`; treat it as an opaque string. |
| `action` | string | What changed, as one of the [`action` values](https://platform.claude.com/docs/en/manage-claude/compliance-security-posture/events-reference#action-values). |
| `status` | string | The attestation’s value: Completed (`completed`), Accepted risk (`accepted_risk`), or attested as Failed (`control_failed`); absent when the attestation was cleared. |
| `previous_status` | string | The attestation’s value before this change, one of the same three values as `status`; absent when `action` is `attested`. |
| `review_date` | string | The UTC day (ISO 8601 date) on which the attestation is due to end; absent if it was saved with no end date or cleared. |

On an information-only control, the value Reviewed is recorded as `completed`.
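To display these fields, you might map `status` back to its label and parse `review_date` as a date. This is a sketch with hypothetical helpers; it assumes that you supply the `information_only` flag yourself, because the activity does not say which kind of control it is for.

```python
from datetime import date
from typing import Optional

STATUS_LABELS = {
    "completed": "Completed",
    "accepted_risk": "Accepted risk",
    "control_failed": "Failed",
}


# Hypothetical helper. Assumption: information_only comes from your own records.
def status_label(status: Optional[str], information_only: bool = False) -> Optional[str]:
    """Return a display label for status or previous_status."""
    if information_only and status == "completed":
        return "Reviewed"
    # An unlisted value, or None for an absent one, is returned unchanged.
    return STATUS_LABELS.get(status, status)


# Hypothetical helper. Assumption: review_date has the YYYY-MM-DD form.
def parse_review_date(value: Optional[str]) -> Optional[date]:
    """Return the UTC end day, or None if the field is absent."""
    return date.fromisoformat(value) if value else None
```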

### `action` values

| `action` | Meaning |
| ----- | ----- |
| `attested` | An attestation was recorded for a control that had none. |
| `changed` | An attestation was saved again with another value. |
| `renewed` | An attestation was saved again with the same value. |
| `cleared` | A person cleared an attestation. |
| `lapsed` | An attestation ended automatically, not by a person. |

On or before October 23, 2026 (UTC), a `changed` activity can also record a save with the same value. Such an activity has a `created_at` on or before that day and a `status` that equals `previous_status`.
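If you want older same-value saves to match newer ones, you can relabel them as `renewed` on your side. This minimal sketch uses a hypothetical `effective_action` helper and assumes that `created_at` has the same form as in the example on this page.

```python
from datetime import date, datetime, timezone
from typing import Any, Dict, Optional

# Last UTC day on which "changed" can also mean a same-value save.
LAST_AMBIGUOUS_DAY = date(2026, 10, 23)


# Hypothetical helper, for illustration only.
def effective_action(activity: Dict[str, Any]) -> Optional[str]:
    """Return action, relabeling an early same-value "changed" as "renewed"."""
    action = activity.get("action")
    if action != "changed":
        return action
    # Before Python 3.11, fromisoformat does not accept a trailing "Z".
    created = datetime.fromisoformat(activity["created_at"].replace("Z", "+00:00"))
    created_day = created.astimezone(timezone.utc).date()
    status = activity.get("status")
    same_value = status is not None and status == activity.get("previous_status")
    if created_day <= LAST_AMBIGUOUS_DAY and same_value:
        return "renewed"
    return action
```

Store the relabeled value next to the original `action` rather than in place of it, so that your copy still matches the feed.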

On `renewed` and `lapsed` activities, `status` equals `previous_status`. A save with the same value after a `lapsed` activity is recorded as `renewed`, not `attested`.
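These rules matter when you replay activities: `attested` is not the only action that puts an attestation in effect, because `renewed` can follow `lapsed`. The following sketch, with a hypothetical `last_recorded_state` helper and `in_effect` key, assumes a list of attestation activities that each have a `created_at`.

```python
from datetime import datetime
from typing import Any, Dict, Iterable

SAVES = {"attested", "changed", "renewed"}
ENDS = {"cleared", "lapsed"}


# Hypothetical helper; "in_effect" is an illustrative key name.
def last_recorded_state(activities: Iterable[Dict[str, Any]]) -> Dict[Any, Dict[str, Any]]:
    """Return the state implied by the latest activity for each control."""
    ordered = sorted(
        activities,
        key=lambda a: datetime.fromisoformat(a["created_at"].replace("Z", "+00:00")),
    )
    state = {}
    for activity in ordered:
        action = activity.get("action")
        if action in SAVES:
            in_effect = True
        elif action in ENDS:
            in_effect = False
        else:
            in_effect = None  # Unlisted action: do not guess.
        # A later activity overwrites an earlier one for the same control.
        state[activity.get("control")] = {
            "in_effect": in_effect,
            "status": activity.get("status"),
        }
    return state
```

The result reflects only what the feed recorded, so treat it as the last recorded state, not the current one.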

### What a `lapsed` activity means

A `lapsed` activity means that the check result or the control’s current value differs from the one that the attestation was saved against. The current value can change even when no setting changed, for example, when Anthropic rewords it. `status` is the value that ended, which can be any of the three. An attestation of a manual control never gets a `lapsed` activity. The activity can come later than the change that caused it.
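For that reason, a `lapsed` activity works better as a prompt to review the control than as proof that someone changed a setting. This sketch collects lapses into review items; the `lapses_to_review` helper and its output keys are hypothetical.

```python
from typing import Any, Dict, Iterable, List


# Hypothetical helper; the output key names are illustrative.
def lapses_to_review(activities: Iterable[Dict[str, Any]]) -> List[Dict[str, Any]]:
    """Return one review item for each lapsed activity."""
    return [
        {
            "control": activity.get("control"),
            # status is the value that ended, not a new value.
            "ended_status": activity.get("status"),
            # The cause can be earlier than this time, so search backward from it.
            "recorded_at": activity.get("created_at"),
        }
        for activity in activities
        if activity.get("action") == "lapsed"
    ]
```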

### Example

```json
{
  "id": "activity_01Hq7ZtYc4Vb2NmKx8RsPd3W",
  "type": "org_security_control_attestation_updated",
  "created_at": "2026-10-20T15:04:00.220114Z",
  "organization_id": "org_01JuY4bkwkH1x4PodBJaWmh2",
  "organization_uuid": "91012d09-e48b-438e-a489-1bebfd8fa6f9",
  "actor": {
    "type": "user_actor",
    "email_address": "priya@example.com",
    "user_id": "user_01WxYzAbCdEfGhJkMnPqRsTu",
    "ip_address": "192.0.2.34",
    "user_agent": "Mozilla/5.0..."
  },
  "control": "directory_sync_enabled",
  "action": "attested",
  "status": "accepted_risk"
}
```
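This activity has no `previous_status`, because `action` is `attested`, and no `review_date`, because the attestation was saved with no end date. The following sketch turns a shortened copy of it into one log line; the `summarize` helper and the line format are hypothetical.

```python
import json
from typing import Any, Dict

RAW = """{
  "created_at": "2026-10-20T15:04:00.220114Z",
  "actor": {"type": "user_actor", "email_address": "priya@example.com"},
  "control": "directory_sync_enabled",
  "action": "attested",
  "status": "accepted_risk"
}"""


# Hypothetical helper and line format, for illustration only.
def summarize(activity: Dict[str, Any]) -> str:
    """Format an attestation activity as a single line of text."""
    actor = activity.get("actor") or {}
    # Fall back to the actor type when no email address is present.
    who = actor.get("email_address") or actor.get("type") or "unknown"
    before = activity.get("previous_status") or "none"
    after = activity.get("status") or "none"
    ends = activity.get("review_date") or "none"
    return (
        f"{who} {activity.get('action')} {activity.get('control')}: "
        f"{before} -> {after} (end date: {ends})"
    )


print(summarize(json.loads(RAW)))
# priya@example.com attested directory_sync_enabled: none -> accepted_risk (end date: none)
```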

## What the feed does not record

Do not read the absence of an activity as a sign that nothing changed. For current results, see [Security posture results reference](https://platform.claude.com/docs/en/manage-claude/compliance-security-posture/results-reference); its endpoint can omit a control that an activity names.

The feed does not record the following:

* Changes from before the [Activity Feed](https://platform.claude.com/docs/en/manage-claude/compliance-activity-feed) began recording these activities for the organization, or while the Compliance API was off. The feed never adds activities for them later.
* Rarely, a change of any kind: the feed can occasionally miss one.
* Every end date that arrives: not all of them get an activity, so do not wait for one.
* Each time the Security posture page is turned off or on: do not rely on a [detection rule](https://platform.claude.com/docs/en/manage-claude/compliance-security-posture/detect-changes) to detect it.
* Comments saved with an attestation, or any indication that a comment exists. Changing a comment takes a new save, which the feed records like any other save with the same value (see [`action` values](https://platform.claude.com/docs/en/manage-claude/compliance-security-posture/events-reference#action-values)).
* Which kind of control an attestation is for: automatic, manual, or information-only.
* Every change that could end an attestation: not all of them get a `lapsed` activity.
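Because an end date can arrive with no activity, one option is to track `review_date` yourself. This minimal sketch assumes that you keep the latest activity for each control, and it counts the end day itself as due; the `controls_due` helper is hypothetical.

```python
from datetime import date, datetime, timezone
from typing import Any, Dict, List, Optional


# Hypothetical helper. Assumption: latest maps each control to its newest activity.
def controls_due(latest: Dict[str, Dict[str, Any]], today: Optional[date] = None) -> List[str]:
    """Return the controls whose last recorded end date is today or earlier."""
    # review_date is a UTC day, so compare it with the current UTC day.
    today = today or datetime.now(timezone.utc).date()
    due = []
    for control, activity in latest.items():
        if activity.get("action") in ("cleared", "lapsed"):
            continue  # The feed already recorded the end of this attestation.
        review_date = activity.get("review_date")
        # Assumption: the end day itself counts as due.
        if review_date and date.fromisoformat(review_date) <= today:
            due.append(control)
    return sorted(due)
```

Treat the output as a list of controls to check against current results, since a later change might be missing from the feed.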