---
title: Security posture results reference
url: https://platform.claude.com/docs/en/manage-claude/compliance-security-posture/results-reference
description: "Look up the Compliance API endpoint that returns an organization's current Security posture results: the request, the response fields, what each status means, and the errors."
---

<Note>
  To enable the Compliance API, see [Set up the Compliance API](https://platform.claude.com/docs/en/manage-claude/compliance-api-access).
</Note>

This endpoint returns an entry for most of an organization’s security controls, evaluated at the time of the request. Each entry’s `attestation` field holds the control’s [Security posture attestation](https://platform.claude.com/docs/en/manage-claude/compliance-security-posture/overview#attestations) or `null`. A `null` does not prove that nobody attested: [How an attestation shows in the response](https://platform.claude.com/docs/en/manage-claude/compliance-security-posture/results-reference#how-an-attestation-shows-in-the-response) lists which attestations the response shows.

You need a Compliance Access Key that covers the organization, with the `read:compliance_org_data` or `read:org_audit` scope. [Security posture availability](https://platform.claude.com/docs/en/manage-claude/compliance-security-posture/overview#availability) says which organizations can be read.

## Request

Send a `GET` request to `/v1/compliance/organizations/{organization_id}/security_posture`. Each call reads one organization, and the response is not paginated. The endpoint has no subresources, such as one for a single control or for a summary.

```bash cURL
curl --fail-with-body -sS \
  "https://api.anthropic.com/v1/compliance/organizations/91012d09-e48b-438e-a489-1bebfd8fa6f9/security_posture" \
  -H "x-api-key: $ANTHROPIC_COMPLIANCE_ACCESS_KEY" \
  -H "anthropic-version: 2026-10-21"
```

| Item | Rule |
| ----- | ----- |
| `organization_id` | The `uuid` of a [linked organization](https://platform.claude.com/docs/en/manage-claude/compliance-api#how-the-compliance-api-works) from [List organizations](https://platform.claude.com/docs/en/manage-claude/compliance-org-data#list-organizations); any other value returns 404. |
| Key | A [key for the parent organization](https://platform.claude.com/docs/en/manage-claude/compliance-api-access#set-up-the-compliance-api) can name any linked organization, and a key for a single organization can name only that organization. |
| `anthropic-version` | Required; a request without it returns 400. |
| Query parameters | None; a request with any query parameter returns 400. |
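
The following is a minimal sketch of the same request in Python, using only the standard library. The URL, headers, and environment variable come from the cURL example; the function names and the 30-second timeout are assumptions for illustration.

```python
import json
import os
import urllib.request

BASE_URL = "https://api.anthropic.com"


def build_posture_request(organization_id: str, api_key: str) -> urllib.request.Request:
    """Hypothetical helper: build the GET request for one organization."""
    # No query string is added, because any query parameter returns 400.
    url = f"{BASE_URL}/v1/compliance/organizations/{organization_id}/security_posture"
    headers = {
        "x-api-key": api_key,
        # Required: a request without this header returns 400.
        "anthropic-version": "2026-10-21",
    }
    return urllib.request.Request(url, headers=headers, method="GET")


def fetch_posture(organization_id: str) -> dict:
    """Hypothetical helper: send the request and decode the JSON body."""
    api_key = os.environ["ANTHROPIC_COMPLIANCE_ACCESS_KEY"]
    request = build_posture_request(organization_id, api_key)
    # The timeout value is an assumption. urlopen raises HTTPError on 4xx and 5xx.
    with urllib.request.urlopen(request, timeout=30) as response:
        return json.load(response)
```

Because each call reads one organization, covering several linked organizations takes one call for each `uuid`.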

## Response

The following abridged example shows four of the controls that a response can contain. It is the response to a key that holds `read:compliance_org_data` and `read:compliance_user_data`.

```json Response
{
  "type": "security_posture",
  "organization_id": "91012d09-e48b-438e-a489-1bebfd8fa6f9",
  "evaluated_at": "2027-02-09T09:00:02.417305Z",
  "comments_status": "not_enabled",
  "controls": [
    {
      "id": "sso_enabled",
      "display_name": "Single sign-on (SSO)",
      "section": "identity_access",
      "setting_name": "sso_enabled",
      "status": "passed",
      "rating": "passed",
      "current_value": "On",
      "desired_state": "On",
      "attestation": null
    },
    {
      "id": "directory_sync_enabled",
      "display_name": "Directory sync (SCIM)",
      "section": "identity_access",
      "setting_name": "directory_sync_enabled",
      "status": "failed_check_accepted_risk",
      "rating": "passed",
      "current_value": "Off",
      "desired_state": "On",
      "attestation": {
        "state": "in_force",
        "attested_at": "2026-10-20T15:04:00.220114Z",
        "comment": null,
        "attested_by": {
          "type": "user_actor",
          "user_id": "user_01WxYzAbCdEfGhJkMnPqRsTu"
        }
      }
    },
    {
      "id": "allowed_invite_domains",
      "display_name": "Allowed email domains",
      "section": "identity_access",
      "setting_name": "allowed_invite_domains",
      "status": "descriptive",
      "rating": "descriptive",
      "current_value": "example.com",
      "desired_state": null,
      "attestation": null
    },
    {
      "id": "oauth_conditional_access",
      "display_name": "OAuth conditional access on connected SaaS",
      "section": "connectors_integrations",
      "setting_name": null,
      "status": "not_attested",
      "rating": "not_attested",
      "current_value": null,
      "desired_state": "Completed",
      "attestation": {
        "state": "review_due",
        "attested_at": "2026-11-02T09:30:00.008771Z",
        "comment": null,
        "attested_by": {
          "type": "user_actor",
          "user_id": "user_01AbCdEfGhJkLmNpQrStUvWx"
        }
      }
    }
  ]
}
```

Every field is always present, and a field with no value is `null`, never left out. A timestamp has either no fractional digits or six, so parse timestamps before you compare them instead of comparing them as strings.
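
This short sketch shows how a string comparison can put two times in the wrong order. It assumes that times end in `Z`, as in the example response; `parse_time` and the whole-second value are illustrative.

```python
from datetime import datetime


def parse_time(value: str) -> datetime:
    """Hypothetical helper: parse an RFC 3339 UTC time from the response."""
    # Assumes a trailing "Z". Python before 3.11 does not accept it directly.
    return datetime.fromisoformat(value.replace("Z", "+00:00"))


whole = "2027-02-09T09:00:02Z"  # illustrative value with no fractional digits
fractional = "2027-02-09T09:00:02.417305Z"  # six fractional digits

# "Z" sorts after ".", so the string comparison gets the order wrong.
print(whole < fractional)  # False
print(parse_time(whole) < parse_time(fractional))  # True
```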

### Top-level fields

| Field | Type | Description |
| ----- | ----- | ----- |
| `type` | string | Always `security_posture`. |
| `organization_id` | string | The organization’s UUID. |
| `evaluated_at` | string (RFC 3339, UTC) | The time at which every control was evaluated. |
| `comments_status` | string | Whether attestation comments were read; see [Who attested, and comments](https://platform.claude.com/docs/en/manage-claude/compliance-security-posture/results-reference#who-attested-and-comments). |
| `controls` | array of objects | The organization’s controls, never empty. |

### `controls[]` fields

| Field | Type | Description |
| ----- | ----- | ----- |
| `id` | string | The control’s identifier, which is the same for every organization and never changes. |
| `display_name` | string | The control’s display name, as English display text whose wording can change. |
| `section` | string | The section that the control belongs to, one of the 10 listed after this table; more values can be added, so treat an unknown one as a section of its own. |
| `setting_name` | string or null | The `name` of the entry in the organization’s effective settings that this control reads; `null` when it reads no such entry. |
| `status` | string | The reason for the control’s result; see [Status values](https://platform.claude.com/docs/en/manage-claude/compliance-security-posture/results-reference#status-values). |
| `rating` | string | The control’s result, which follows from `status`; see [Status values](https://platform.claude.com/docs/en/manage-claude/compliance-security-posture/results-reference#status-values). |
| `current_value` | string or null | The current value, as English display text whose wording can change; `null` on a manual control or when no value was read. |
| `desired_state` | string or null | The recommended value, as English display text whose wording can change; `null` when there is none for this organization. |
| `attestation` | object or null | The attestation that the response shows, even while it is not in effect; `null` while `status` is `descriptive`, `not_applicable`, or `not_evaluated`, and in the cases under [How an attestation shows in the response](https://platform.claude.com/docs/en/manage-claude/compliance-security-posture/results-reference#how-an-attestation-shows-in-the-response). |

`section` is one of `identity_access`, `data_privacy`, `capabilities`, `connectors_integrations`, `chats_desktop_mdm`, `cowork_admin_console`, `cowork_desktop_mdm`, `claude_code_admin_console`, `claude_code_managed_settings`, or `healthy_adoption`.

To compare values in code, do not rely on the display text; look up `setting_name` in the [effective settings](https://platform.claude.com/docs/en/manage-claude/compliance-org-data#get-effective-organization-settings) of the same organization. The lookup might find no entry, and two controls can share one `setting_name`.
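
One way to do this lookup is sketched here. It assumes that you already have the effective settings as a list of objects that each carry a `name`; the function name is hypothetical.

```python
from typing import Optional


def match_settings(controls: list, settings: list) -> dict:
    """Hypothetical helper: map each control id to its settings entry, or None."""
    # Assumption: `settings` is a list of objects that each have a "name" key.
    by_name = {entry["name"]: entry for entry in settings}

    matches = {}
    for control in controls:
        name: Optional[str] = control["setting_name"]
        # None covers both a null setting_name and a lookup that finds no entry.
        matches[control["id"]] = by_name.get(name) if name is not None else None
    return matches
```

The result is keyed by `id` rather than by `setting_name`, so two controls that share a setting each keep their own entry.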

### `attestation` fields

| Field | Type | Description |
| ----- | ----- | ----- |
| `state` | string or null | Whether the attestation is in effect (`null` means it is); see [Attestation states](https://platform.claude.com/docs/en/manage-claude/compliance-security-posture/results-reference#attestation-states). |
| `attested_at` | string (RFC 3339, UTC) | When the attestation was made. |
| `comment` | string or null | The comment saved with the attestation, of at most 2,000 characters; `null` if there is none or if `comments_status` is not `available`. |
| `attested_by` | object or null | The person who attested; `null` when the key holds neither `read:compliance_user_data` nor `read:org_audit`, when that person’s account has been deleted or is being deleted, or when the endpoint does not return who attested for the organization. |

### `attested_by` fields

| Field | Type | Description |
| ----- | ----- | ----- |
| `type` | string | Always `user_actor`. |
| `user_id` | string | The user’s ID, which starts with `user_`. |

## Status values

`status` gives the reason for a control’s result, and each status has one `rating`.

| `status` | Kind of control | Meaning | `rating` | On the page |
| ----- | ----- | ----- | ----- | ----- |
| `passed` | automatic | The current value meets the recommended value. | `passed` | Passed |
| `matches_profile` | automatic | The current value equals the recommended value. | `passed` | Passed |
| `exceeds_baseline` | automatic | The current value is stricter than the recommended value. | `passed` | Passed |
| `failed_check_accepted_risk` | automatic | The automatic check fails, and an accepted risk is in effect. | `passed` | Passed |
| `failed` | automatic or manual | The current value does not meet the recommended value, or an attestation that the response leaves out gives this result. | `failed` | Failed, or Passed with a Completed attestation in effect |
| `review` | automatic | The current value is looser than the recommended value. | `failed` | Failed |
| `attested_completed` | manual | An attestation with the value Completed (`completed`) is in effect. | `passed` | Passed |
| `attested_accepted_risk` | manual | An attestation with the value Accepted risk (`accepted_risk`) is in effect. | `passed` | Passed |
| `not_attested` | manual | No attestation is in effect. | `not_attested` | Not attested |
| `attestation_not_enabled` | manual | Nobody can attest to the control. | `not_attested` | Descriptive |
| `descriptive` | information-only | The control is reported, not rated. | `descriptive` | Descriptive |
| `not_applicable` | any | The control does not apply to the organization. | `descriptive` | Descriptive |
| `not_evaluated` | any | The setting, or another setting that decides whether the control applies, could not be read. | `descriptive` | Descriptive |

No field names the kind of control; for `failed`, a `null` `current_value` marks a manual control. More values can be added, so count a control with an unknown `status` by its `rating` and read an unknown `rating` as not Passed. The status `review` and the attestation state `review_due` are not related.
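
These rules can be sketched as two small checks. The function names and return values are assumptions; the fields and the values they compare come from this page.

```python
from typing import Optional


def is_passed(control: dict) -> bool:
    """Hypothetical helper: decide by rating, so an unknown status still counts."""
    # Any rating other than "passed", including an unknown one, is not Passed.
    return control["rating"] == "passed"


def kind_of_failed_control(control: dict) -> Optional[str]:
    """Hypothetical helper: tell manual from automatic when status is "failed"."""
    if control["status"] != "failed":
        return None  # The current_value rule is stated only for "failed".
    return "manual" if control["current_value"] is None else "automatic"
```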

## Attestation states

`state` says whether the attestation that the response shows is in effect.

| `state` | Meaning |
| ----- | ----- |
| `in_force` | The attestation is in effect. |
| `null` | The attestation is in effect, the same as `in_force`. This state appears only on a manual control. |
| `review_due` | The attestation’s end date has been reached. |
| `setting_changed` | The check fails on a value other than the one whose risk was accepted, or the accepted risk was already recorded as ended. |
| `check_passing` | The check passes, so there is no risk to accept. |

When more than one reason applies, the response gives the first that applies, in this order: `check_passing`, `setting_changed`, `review_due`. An attestation stops being in effect at 00:00 UTC on its end date. The response does not include the end date, so rely on `state`; a saved end date appears as the attestation activity’s [`review_date`](https://platform.claude.com/docs/en/manage-claude/compliance-security-posture/events-reference#attestation-activity). Read an unknown `state` as not in effect.
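
A `null` `state` and a `null` `attestation` mean different things, so code has to keep them apart. A minimal sketch, with a hypothetical function name:

```python
from typing import Optional


def shown_attestation_in_effect(attestation: Optional[dict]) -> bool:
    """Hypothetical helper: True when the response shows an attestation in effect."""
    if attestation is None:
        # Nothing is shown. An attestation that the response leaves out may still exist.
        return False
    # Only "in_force" and null mean in effect; unknown states fall through to False.
    return attestation["state"] in ("in_force", None)
```

Listing the two in-effect values, rather than the three not-in-effect ones, makes any new `state` read as not in effect.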

## How an attestation shows in the response

The response shows some attestations and leaves others out, so a `null` `attestation` does not prove that nobody attested.

| Kind of control | Attested as | `status` | `rating` | `attestation` |
| ----- | ----- | ----- | ----- | ----- |
| Manual | No attestation | `not_attested`, or `attestation_not_enabled` where nobody can attest | `not_attested` | `null` |
| Manual | Completed | `attested_completed` | `passed` | Shown |
| Manual | Accepted risk | `attested_accepted_risk` | `passed` | Shown |
| Manual | Failed (`control_failed`) | `failed` | `failed` | `null`: never shown |
| Automatic, check failed | No attestation | `failed` or `review` | `failed` | `null` |
| Automatic, check failed | Accepted risk | `failed_check_accepted_risk` | `passed` | Shown |
| Automatic, check failed | Completed | `failed`, even where the automatic check gives `review` | `failed` | `null`: never shown |
| Automatic, check failed | Failed | The `status` the automatic check gives | `failed` | `null`: never shown |
| Automatic, check passed | No attestation | `passed`, `matches_profile`, or `exceeds_baseline` | `passed` | `null` |
| Automatic, check passed | Completed | The `status` the automatic check gives | `passed` | `null`: never shown |
| Automatic, check passed | Accepted risk | The `status` the automatic check gives | `passed` | `null` while the check passes on the accepted value |
| Automatic, check passed | Failed | `failed` | `failed` | `null`: never shown |
| Information-only | Any value | `descriptive` | `descriptive` | `null`: never shown |
| Any, while the attestation is not in effect | A value that an earlier row shows | As with no attestation | As with no attestation | Shown, with a `state` other than `in_force` or `null` |
| Any, while the attestation is not in effect | A value that an earlier row leaves out | As with no attestation | As with no attestation | `null` |

Every row except the last two applies while the attestation is in effect. On an automatic control, an attestation is not in effect while the value that the check reads differs from the value that the attestation was saved on. Every attestation that the response shows on an automatic control is an accepted risk. The [Activity Feed](https://platform.claude.com/docs/en/manage-claude/compliance-activity-feed) also records attestations of the kinds that the response leaves out.
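
Because every attestation shown on an automatic control is an accepted risk, you can list the accepted risks on automatic controls that are no longer in effect. This sketch infers the kind of control from `status` and `current_value`, as described under Status values; the names are hypothetical, and a control with an unknown `status` is skipped.

```python
# Statuses that the Status values table lists only for automatic controls.
AUTOMATIC_ONLY_STATUSES = {
    "passed",
    "matches_profile",
    "exceeds_baseline",
    "failed_check_accepted_risk",
    "review",
}


def is_automatic(control: dict) -> bool:
    """Hypothetical helper: infer whether a control is automatic."""
    if control["status"] == "failed":
        # For "failed", a null current_value marks a manual control.
        return control["current_value"] is not None
    return control["status"] in AUTOMATIC_ONLY_STATUSES


def lapsed_accepted_risks(controls: list) -> dict:
    """Hypothetical helper: map control id to state for lapsed accepted risks."""
    return {
        control["id"]: control["attestation"]["state"]
        for control in controls
        if is_automatic(control)
        and control["attestation"] is not None
        and control["attestation"]["state"] not in ("in_force", None)
    }
```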

## Count results

The response holds no score and no counts, overall or by group. On the Security posture page, the summary line says how many controls passed and how many controls the page counts. To count as the summary line does, count these entries:

| Number | Entries that it counts |
| ----- | ----- |
| Controls that passed | Entries rated `passed` |
| Total | Entries rated `passed`, `failed`, or `not_attested`, except those whose `status` is `attestation_not_enabled` |

The page shows the `attestation_not_enabled` entries as Descriptive and does not count them. Entries rated `descriptive` are in neither number.
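
A minimal sketch of this count follows, run on the `status` and `rating` values of the four controls in the example response. The function name is hypothetical.

```python
COUNTED_RATINGS = {"passed", "failed", "not_attested"}


def count_summary(controls: list) -> tuple:
    """Hypothetical helper: return (passed, total) as the summary line counts them."""
    passed = sum(1 for c in controls if c["rating"] == "passed")
    total = sum(
        1
        for c in controls
        if c["rating"] in COUNTED_RATINGS and c["status"] != "attestation_not_enabled"
    )
    return passed, total


example_controls = [
    {"status": "passed", "rating": "passed"},
    {"status": "failed_check_accepted_risk", "rating": "passed"},
    {"status": "descriptive", "rating": "descriptive"},
    {"status": "not_attested", "rating": "not_attested"},
]
print(count_summary(example_controls))  # (2, 3)
```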

Your result can differ from the page’s figure for reasons such as these:

* The response leaves out some controls that the page counts, so both of your numbers can be lower than the page’s.
* An automatic control can have a failing check and a Completed attestation in effect. The page shows it as Passed, but the response rates it `failed`, so your `failed` count can be higher than the page’s, and your `passed` count lower.
* Each request evaluates every control again, and so does each load of the page. A setting can change between your request and the page load, or it can be unreadable for one and not the other.

The response does not name the controls that it leaves out. Do not count such a control as Passed. Comparing `id` values with the organization’s earlier responses finds a control that an earlier response listed and this response omits, but it cannot find a control that no response has listed.
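
This comparison can be sketched as a set difference, assuming that you have stored earlier responses for the same organization. The function name is hypothetical.

```python
def omitted_control_ids(earlier_responses: list, current_response: dict) -> set:
    """Hypothetical helper: ids that an earlier response listed and this one omits."""
    # Assumption: earlier_responses are stored responses for the same organization.
    seen = {c["id"] for response in earlier_responses for c in response["controls"]}
    current = {c["id"] for c in current_response["controls"]}
    # A control that no response has ever listed is in neither set.
    return seen - current
```

The comparison uses `id` because it never changes, unlike `display_name`.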

Check four things when you count controls by `rating`.

| If you count | Also check |
| ----- | ----- |
| Passed (`passed`) | It includes every control with an accepted risk in effect, so look for `failed_check_accepted_risk` and `attested_accepted_risk`. |
| Failed (`failed`) | It includes a control attested as Failed (`control_failed`) and a failing automatic check with a Completed attestation in effect, which the Security posture page shows as Passed. |
| Not attested (`not_attested`) | It includes the entries whose `status` is `attestation_not_enabled`, which the Security posture page shows as Descriptive. |
| Descriptive (`descriptive`) | It can hide a control that could not be read, so look for `not_evaluated`. |
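
Breaking each `rating` down by `status` brings most of these cases into view. The following is a sketch with a hypothetical function name and made-up entries. It cannot separate a failing check with a Completed attestation from other `failed` entries, because the response does not show that attestation.

```python
from collections import Counter, defaultdict


def statuses_by_rating(controls: list) -> dict:
    """Hypothetical helper: count the statuses inside each rating."""
    breakdown = defaultdict(Counter)
    for control in controls:
        breakdown[control["rating"]][control["status"]] += 1
    return dict(breakdown)


# Made-up entries for illustration.
sample = [
    {"status": "passed", "rating": "passed"},
    {"status": "attested_accepted_risk", "rating": "passed"},
    {"status": "not_evaluated", "rating": "descriptive"},
]
breakdown = statuses_by_rating(sample)

# Passed entries that rest on an accepted risk.
accepted_risks = (
    breakdown["passed"]["failed_check_accepted_risk"]
    + breakdown["passed"]["attested_accepted_risk"]
)
# Descriptive entries whose setting could not be read.
unread = breakdown["descriptive"]["not_evaluated"]
print(accepted_risks, unread)  # 1 1
```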

The Security posture page groups controls by product, and you cannot rebuild those groups from the response: the only grouping field is `section`, and the page does not make its groups from sections alone. You can count by `section`, but the rows differ from the page’s.
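
If section-level numbers are enough for your report, a sketch like this one applies the summary-line rules to each `section`. The function name is hypothetical, and an unknown `section` gets a row of its own.

```python
def count_by_section(controls: list) -> dict:
    """Hypothetical helper: map each section to its passed and total counts."""
    rows = {}
    for control in controls:
        # No fixed list of sections, so a new value becomes its own row.
        row = rows.setdefault(control["section"], {"passed": 0, "total": 0})
        counted = (
            control["rating"] in ("passed", "failed", "not_attested")
            and control["status"] != "attestation_not_enabled"
        )
        if counted:
            row["total"] += 1
        if control["rating"] == "passed":
            row["passed"] += 1
    return rows
```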

## Who attested, and comments

`attested_by` is filled only for a key that holds `read:org_audit`, or that holds both `read:compliance_user_data` and `read:compliance_org_data`. A key with only `read:compliance_user_data` gets a 403. The `user_id` in `attested_by` is the same as the `actor`’s `user_id` on the attestation activity. `attested_by` holds only the user ID: [List organization users](https://platform.claude.com/docs/en/manage-claude/compliance-org-data#list-organization-users) gives the name and email address of each current member. Before you add these scopes, see [Who can see who attested](https://platform.claude.com/docs/en/manage-claude/compliance-security-posture/overview#who-can-see-who-attested).
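
The scope rules can be sketched as follows. The function name and its return values are assumptions, and the sketch looks only at scopes: `attested_by` can still be `null` for the other reasons listed under the `attestation` fields.

```python
def access_for_scopes(scopes: set) -> str:
    """Hypothetical helper: what a key's scopes allow on this endpoint."""
    if "read:org_audit" in scopes:
        return "results_with_attester"
    if "read:compliance_org_data" not in scopes:
        # Includes a key with only read:compliance_user_data.
        return "forbidden"
    if "read:compliance_user_data" in scopes:
        return "results_with_attester"
    # The call is allowed, but every attested_by is null.
    return "results_only"
```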

The endpoint returns no comments, even when the Security posture page shows one: every `comment` is `null`, and `comments_status` is `not_enabled` or `not_permitted`. As a result, `not_enabled` and a `null` comment do not mean that the attestation has no comment. `comments_status` says how to read a `null` comment. The schema defines the following values.

| `comments_status` | Meaning |
| ----- | ----- |
| `not_permitted` | The API key holds neither `read:compliance_user_data` nor `read:org_audit`, so every `comment` and every `attested_by` is `null`. |
| `requires_organization_key` | The API key was not created in the organization, as with a key for the parent organization, so every `comment` is `null`. Retrying does not help. |
| `available` | Comments were read, so a `null` comment means that there is none or that it was saved moments ago. |
| `not_enabled` | This endpoint does not return comments for the organization, so every `comment` is `null`. |
| `unavailable` | Comments could not be read for this response; a later request might succeed, but some causes last until the customer acts. |

More values can be added; read an unknown one as `unavailable`.
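
A minimal sketch of reading a comment with `comments_status` follows. The function names and the labels that they return are hypothetical.

```python
from typing import Optional

KNOWN_COMMENTS_STATUSES = {
    "not_permitted",
    "requires_organization_key",
    "available",
    "not_enabled",
    "unavailable",
}


def normalize_comments_status(value: str) -> str:
    """Hypothetical helper: read an unknown value as "unavailable"."""
    return value if value in KNOWN_COMMENTS_STATUSES else "unavailable"


def describe_comment(comment: Optional[str], comments_status: str) -> str:
    """Hypothetical helper: text to show for one attestation's comment."""
    if comment is not None:
        return comment
    status = normalize_comments_status(comments_status)
    if status == "available":
        # Comments were read: there is none, or it was saved moments ago.
        return "(none found)"
    # Comments were not read, so a comment may exist.
    return f"(unknown: {status})"
```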

## Errors

Errors use the same body as the rest of the Compliance API. [Handle Compliance API errors](https://platform.claude.com/docs/en/manage-claude/compliance-errors) describes that body. This table lists the errors that this endpoint returns in its own way.

| Status and `error.type` | When | What to do |
| ----- | ----- | ----- |
| 400 `invalid_request_error` | `anthropic-version` is missing or invalid, the Compliance API is not enabled for the parent organization, or there is a query parameter. | Fix what `error.message` names. |
| 401 `authentication_error` | The key is missing, not recognized, or not a Compliance Access Key or Admin API key. | Send a valid Compliance Access Key in `x-api-key`. |
| 403 `permission_error` | The key may not call this endpoint, usually because it lacks both `read:compliance_org_data` and `read:org_audit`. | Use a key with either scope. |
| 404 `not_found_error` | See the causes listed after this table. | Do not retry at once. A 404 does not mean that the organization has no failed controls. |
| 429 `rate_limit_error` | The shared Compliance API rate limit, or this endpoint’s lower limit, is used up; `error.message` says which. | Wait for `retry-after`; see [429 Too Many Requests](https://platform.claude.com/docs/en/manage-claude/compliance-errors#429-too-many-requests). |
| 503 `overloaded_error`, with `error.details.error_code` of `posture_evaluation_failed` | The result could not be produced. | Wait for `retry-after`, then retry; if it recurs for one organization on later runs, contact Anthropic support once. |
| 503 with no `error_code`, or 504 `timeout_error` | A temporary failure. | Retry with exponential backoff. |

Causes of a 404:

* `organization_id` is not a UUID, names no organization, or names a deleted one.
* `organization_id` names the parent organization, an organization under another parent, or one that a single-organization key does not cover.
* The organization is not on Claude Enterprise, or Security posture is not available to it, as with a Claude Console organization.
* The Security posture page has been turned off for the organization (see [Security posture availability](https://platform.claude.com/docs/en/manage-claude/compliance-security-posture/overview#availability)).
* Security posture is available to the organization, but the endpoint does not serve it.
* Availability could not be checked; a later request can succeed.

Every 404 has the same body, and a request to a path that does not exist gets that body too, so the body does not tell you which cause applies.
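
The retry advice in the errors table can be sketched as one decision function. The function name is hypothetical. The backoff schedule and the handling of 500, 502, and 529 responses follow [Handle Compliance API errors](https://platform.claude.com/docs/en/manage-claude/compliance-errors).

```python
from typing import Optional


def retry_delay(
    status: int,
    body: dict,
    retry_after: Optional[str],
    x_should_retry: Optional[str],
    attempt: int,
) -> Optional[float]:
    """Hypothetical helper: seconds to wait before retrying, or None for no retry."""
    details = (body.get("error") or {}).get("details") or {}
    error_code = details.get("error_code")
    # Exponential backoff of 1, 2, 4, ... seconds, capped at 60.
    backoff = min(2.0 ** attempt, 60.0)

    if status == 429 or (status == 503 and error_code == "posture_evaluation_failed"):
        # Wait for retry-after, in seconds; this helper uses backoff if it is missing.
        return float(retry_after) if retry_after is not None else backoff
    if (
        (status == 503 and error_code is None) or status in (502, 504, 529)
    ) and x_should_retry != "false":
        return backoff
    if status == 500 and x_should_retry != "false":
        return backoff
    # 400, 401, and 403 need a fix first, and a 404 is not retried at once.
    # A 500, 502, 504, 529, or a 503 with no error_code is not retried
    # when x-should-retry is false.
    return None
```

When the function returns `None` for a 404, record the organization as not read rather than as having no failed controls, and try it again on a later run.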

## Freshness and side effects

The endpoint evaluates every control when you call it, and `evaluated_at` is that time.

* A change from the last few minutes might not show.
* A result can change even when no setting changed, for example when an attestation reaches its end date or Anthropic changes a recommended value.
* If Anthropic rewords a current value, an accepted risk on that value is no longer in effect.
* A call stores no result and ends no attestation.
* A request with either a key for the parent organization or a key for a single organization on Claude Enterprise records one `compliance_api_accessed` activity, whether it succeeds or fails, provided that it passes the key, scope, and version checks and has no query parameter. The activity’s `url` names the organization read, and `organization_uuid` is `null` for a key for the parent organization.
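
Because a call stores no result, tracking changes over time means keeping responses yourself. This sketch assumes two stored responses for one organization and lists the controls whose `status` changed; the function name is hypothetical.

```python
def status_changes(previous: dict, current: dict) -> dict:
    """Hypothetical helper: map control id to (old status, new status)."""
    # Assumption: both responses are for the same organization.
    before = {c["id"]: c["status"] for c in previous["controls"]}
    changes = {}
    for control in current["controls"]:
        old = before.get(control["id"])
        # Controls that appear in only one response are skipped.
        if old is not None and old != control["status"]:
            changes[control["id"]] = (old, control["status"])
    return changes
```

A change in this list does not prove that someone changed a setting; an end date or a new recommended value can also cause it.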