---
title: Send Security posture events to your SIEM
url: https://platform.claude.com/docs/en/manage-claude/compliance-security-posture/send-events
description: Request the Security posture activities from the Compliance API Activity Feed, read one of them field by field, and keep your SIEM current with a scheduled read that catches late activities.
---

<Note>
  To enable the Compliance API, see [Set up the Compliance API](https://platform.claude.com/docs/en/manage-claude/compliance-api-access).
</Note>

This page shows how to use a Compliance Access Key to send Security posture activities, on a schedule, as events to your security information and event management (SIEM) system. The overview says [which organizations have these activities](https://platform.claude.com/docs/en/manage-claude/compliance-security-posture/overview#availability). You need a Compliance Access Key that covers the organization and has the `read:compliance_activities` or `read:org_audit` scope.

## Request the activities

To read only these activities, filter the feed with `activity_types[]`. In this request, `created_at.gte` sets the earliest `created_at` to read, and `order=asc` returns the oldest activities first:

```bash cURL
curl --fail-with-body -sS -G \
  "https://api.anthropic.com/v1/compliance/activities" \
  -H "x-api-key: $ANTHROPIC_COMPLIANCE_ACCESS_KEY" \
  -H "anthropic-version: 2026-10-21" \
  --data-urlencode "activity_types[]=org_security_control_attestation_updated" \
  --data-urlencode "created_at.gte=2026-10-20T00:00:00Z" \
  --data-urlencode "order=asc" \
  --data-urlencode "limit=5000"
```

The [API reference](https://platform.claude.com/docs/en/api/compliance/activities/list) describes each parameter.
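
If you build the request in code, convert the start time to UTC and URL-encode the query. This is a minimal sketch: `build_url` is a hypothetical helper.

```python
from datetime import datetime, timedelta, timezone
from urllib.parse import urlencode

BASE_URL = "https://api.anthropic.com/v1/compliance/activities"


def build_url(earliest: datetime) -> str:
    """Hypothetical helper. `earliest` must be timezone-aware."""
    # Convert to UTC and use the same timestamp format as the cURL request.
    gte = earliest.astimezone(timezone.utc).strftime("%Y-%m-%dT%H:%M:%SZ")
    params = {
        "activity_types[]": "org_security_control_attestation_updated",
        "created_at.gte": gte,
        "order": "asc",
        "limit": 5000,
    }
    return f"{BASE_URL}?{urlencode(params, safe='[]')}"


# 02:00 at UTC+2 is 00:00 UTC, the start time in the cURL request.
url = build_url(datetime(2026, 10, 20, 2, 0, tzinfo=timezone(timedelta(hours=2))))
print(url)
```

`urlencode` encodes both names and values, while cURL's `--data-urlencode "name=value"` encodes only the value. Passing `safe='[]'` keeps the brackets in `activity_types[]` as they are in the cURL request.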

## Read one activity

Each element of the response’s `data` array is an activity like this one.

```json
{
  "id": "activity_01Hq7ZtYc4Vb2NmKx8RsPd3W",
  "type": "org_security_control_attestation_updated",
  "created_at": "2026-10-20T15:04:00.220114Z",
  "organization_id": "org_01JuY4bkwkH1x4PodBJaWmh2",
  "organization_uuid": "91012d09-e48b-438e-a489-1bebfd8fa6f9",
  "actor": {
    "type": "user_actor",
    "email_address": "priya@example.com",
    "user_id": "user_01WxYzAbCdEfGhJkMnPqRsTu",
    "ip_address": "192.0.2.34",
    "user_agent": "Mozilla/5.0..."
  },
  "control": "directory_sync_enabled",
  "action": "attested",
  "status": "accepted_risk"
}
```

* `control` names the [security control](https://platform.claude.com/docs/en/manage-claude/compliance-security-posture/overview#controls), one recommended setting or practice.
* `action` says what happened to the [control’s attestation](https://platform.claude.com/docs/en/manage-claude/compliance-security-posture/overview#attestations), a person’s recorded statement about the control. Here `attested` means one was recorded for a control that had none.
* `status` is the attestation’s value. Here it is Accepted risk (`accepted_risk`): the control is not in place, and the organization accepts the risk.
* `actor` here identifies the [person who attested](https://platform.claude.com/docs/en/manage-claude/compliance-security-posture/overview#who-can-see-who-attested), by user ID and email address.
* `created_at` here is when they attested.

The [Security posture events reference](https://platform.claude.com/docs/en/manage-claude/compliance-security-posture/events-reference) lists more fields and values.
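
One way to turn these fields into a flat SIEM event is sketched here. The `to_event` function and the output field names (`event_id`, `stored_at`, `actor_email`, and so on) are hypothetical, and the sketch assumes some activities may lack the user fields shown in this example.

```python
from datetime import datetime, timezone


def to_event(activity: dict, stored_at: datetime) -> dict:
    """Hypothetical mapping. Rename the output fields to match your SIEM."""
    # Assumption: the actor may not always carry a user ID or email address.
    actor = activity.get("actor") or {}
    return {
        "event_id": activity["id"],
        "event_time": activity["created_at"],
        "stored_at": stored_at.isoformat(),  # When your integration stored it.
        "control": activity.get("control"),
        "action": activity.get("action"),
        "status": activity.get("status"),
        "actor_user_id": actor.get("user_id"),
        "actor_email": actor.get("email_address"),
        "raw": activity,  # Keep the original so no field is lost.
    }


# A shortened copy of the example activity.
activity = {
    "id": "activity_01Hq7ZtYc4Vb2NmKx8RsPd3W",
    "type": "org_security_control_attestation_updated",
    "created_at": "2026-10-20T15:04:00.220114Z",
    "actor": {"type": "user_actor", "email_address": "priya@example.com"},
    "control": "directory_sync_enabled",
    "action": "attested",
    "status": "accepted_risk",
}
event = to_event(activity, datetime.now(timezone.utc))
print(event["control"], event["status"])  # directory_sync_enabled accepted_risk
```

Recording `stored_at` next to `created_at` lets you tell later when an activity arrived late.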

## If the response is empty

An empty `data` array is valid. The feed holds only changes made since it [began recording these activities for the organization](https://platform.claude.com/docs/en/manage-claude/compliance-security-posture/events-reference#what-the-feed-does-not-record), so this request returns nothing until an attestation is made or changed.

Check that the organization [has these activities](https://platform.claude.com/docs/en/manage-claude/compliance-security-posture/overview#availability). Then have someone attest to a control. Wait at least the usual 1-minute indexing lag and repeat the request; these activities can take longer than that to become queryable.
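
The repeat-until-it-appears check can be sketched as follows. `wait_for_activities` and `fetch_page` are hypothetical names: `fetch_page` is assumed to send the request, raise on an HTTP error, and return the parsed JSON body. The attempt count and delay are arbitrary example values.

```python
import time


def wait_for_activities(fetch_page, attempts=10, delay_seconds=60):
    """Hypothetical helper. Returns the first non-empty `data` array, or []."""
    for attempt in range(attempts):
        data = fetch_page()["data"]  # Assumed to raise on an HTTP error.
        if data:
            return data
        if attempt < attempts - 1:
            time.sleep(delay_seconds)  # Empty is valid, so wait and retry.
    return []


# Stand-in responses: one empty page, then one with a made-up activity.
pages = iter([{"data": []}, {"data": [{"id": "activity_example"}]}])
found = wait_for_activities(lambda: next(pages), delay_seconds=0)
print(found)  # [{'id': 'activity_example'}]
```

An empty result after the last attempt is not proof of a fault, because the activity may still become queryable later.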

## Run it on a schedule

Any of these activities can become queryable later than the Activity Feed’s usual 1-minute [indexing lag](https://platform.claude.com/docs/en/manage-claude/compliance-integration-patterns#window-polling), with a `created_at` that is already in the past. An integration that only moves forward, from a cursor or an advancing `created_at.gte`, never sees such an activity once it has moved past that `created_at`. Instead, re-read a fixed look-back window of 4 hours on every run and skip the activities you already stored:

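```python
import json
import os
from datetime import datetime, timedelta, timezone
from urllib.parse import urlencode
from urllib.request import Request, urlopen

URL = "https://api.anthropic.com/v1/compliance/activities"


# Sketch without retries. You supply stored_ids (persisted between runs) and store.
def run(stored_ids, store, look_back=timedelta(hours=4)):
    start = datetime.now(timezone.utc) - look_back
    query = {  # Computed once and reused on every page.
        "activity_types[]": "org_security_control_attestation_updated",
        "created_at.gte": start.strftime("%Y-%m-%dT%H:%M:%SZ"),
        "order": "asc",
        "limit": 5000,
    }
    headers = {"x-api-key": os.environ["ANTHROPIC_COMPLIANCE_ACCESS_KEY"], "anthropic-version": "2026-10-21"}
    cursor = None
    while True:
        params = query if cursor is None else {**query, "after_id": cursor}
        with urlopen(Request(f"{URL}?{urlencode(params)}", headers=headers), timeout=60) as response:
            page = json.load(response)
        for activity in page["data"]:
            if activity["id"] not in stored_ids:  # Skip activities already stored.
                store(activity)
                stored_ids.add(activity["id"])
        if not page["has_more"]:
            break
        cursor = page["last_id"]
```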

* **Run often:** Run the loop as often as your alerts need, for example every 5 minutes.
* **Keep the same query for the whole run:** Compute `created_at.gte`, in UTC and URL-encoded, at the start of each run. Send the same filters and `order` on every page. With `order=asc`, passing `last_id` as `after_id` returns the next page of newer activities. [Paginate results](https://platform.claude.com/docs/en/manage-claude/compliance-activity-feed#paginate-results) explains `after_id` and `last_id`.
* **Deduplicate on `id`:** This step is required, because consecutive runs overlap.
* **Handle failed runs:** If a request fails after the retries in [Handle Compliance API errors](https://platform.claude.com/docs/en/manage-claude/compliance-errors), end the run. The next run reads its whole window again. If runs fail or stop for longer than 4 hours, the next [daily re-read](https://platform.claude.com/docs/en/manage-claude/compliance-security-posture/send-events#re-read-15-days-once-a-day) reads the activities they missed.
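
To see why the look-back window matters, this small simulation compares it with an advancing `created_at.gte`. It is a sketch with made-up data: the two activity IDs, their timings, and the `read` and `simulate` helpers are hypothetical and do not call the API.

```python
from datetime import datetime, timedelta, timezone

T0 = datetime(2026, 10, 20, 15, 0, tzinfo=timezone.utc)

# Hypothetical feed: (id, created_at, time it becomes queryable).
FEED = [
    ("activity_late", T0, T0 + timedelta(hours=2)),
    ("activity_prompt", T0 + timedelta(minutes=4), T0 + timedelta(minutes=5)),
]


def read(now, gte):
    """Stand-in for the API: activities queryable at `now` with created_at >= gte."""
    return [(i, c) for i, c, queryable in FEED if queryable <= now and c >= gte]


def simulate(look_back):
    """Run every 5 minutes for 3 hours. look_back=None means forward-only."""
    stored_ids, gte = set(), T0
    for step in range(1, 37):
        now = T0 + timedelta(minutes=5 * step)
        if look_back is not None:
            gte = now - look_back  # Re-read a fixed window on every run.
        for activity_id, created_at in read(now, gte):
            stored_ids.add(activity_id)  # The set deduplicates on id.
            if look_back is None:
                gte = max(gte, created_at)  # Advance to the newest created_at seen.
    return sorted(stored_ids)


print(simulate(None))  # ['activity_prompt']
print(simulate(timedelta(hours=4)))  # ['activity_late', 'activity_prompt']
```

The forward-only reader moves past the late activity's `created_at` on its first run, so it never asks for that time again.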

## Re-read 15 days once a day

Once a day, run the same loop with a look-back window of 15 days in place of 4 hours. This daily re-read catches an activity that becomes queryable up to 14 days after its `created_at`; the extra day covers the gap between daily re-reads.

* Record the start time of each daily re-read that completes.
* Delete a stored `id` only if you stored it more than 16 days before the latest recorded start.
* If no start is recorded, set `created_at.gte` as far back as you need; the feed keeps activities for 6 years.
* If more than a day has passed since the latest recorded start, run the next daily re-read with `created_at.gte` set to 15 days before that start.
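
These rules can be sketched as two small functions. The names `daily_window_start`, `prune`, and `backfill_start` are hypothetical, and the sketch assumes you keep each stored `id` with the timezone-aware time you stored it.

```python
from datetime import datetime, timedelta, timezone


def daily_window_start(now, latest_start, backfill_start):
    """Hypothetical helper. Returns created_at.gte for the next daily re-read."""
    if latest_start is None:
        return backfill_start  # No completed re-read yet: go back as far as needed.
    if now - latest_start > timedelta(days=1):
        return latest_start - timedelta(days=15)  # Widen the window over the gap.
    return now - timedelta(days=15)


def prune(stored, latest_start):
    """Hypothetical helper. `stored` maps each id to the time it was stored."""
    if latest_start is None:
        return dict(stored)  # Nothing is safe to delete yet.
    cutoff = latest_start - timedelta(days=16)
    # Drop only the ids stored more than 16 days before the latest start.
    return {i: t for i, t in stored.items() if t >= cutoff}


now = datetime(2026, 10, 20, tzinfo=timezone.utc)
latest_start = datetime(2026, 10, 17, tzinfo=timezone.utc)  # Three days ago.
backfill_start = datetime(2026, 1, 1, tzinfo=timezone.utc)  # Example value.
print(daily_window_start(now, latest_start, backfill_start).date())  # 2026-10-02
```

The cutoff is measured from the latest recorded start, not from the current time, so a long outage does not delete IDs that the next re-read can still return.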

## If you already ingest the full feed

An integration that reads the whole Activity Feed already receives these activities, unless its `activity_types[]` filter leaves them out. Check two things:

* **Unrecognized values:** Confirm that your handler passes through any `type` or [field value](https://platform.claude.com/docs/en/manage-claude/compliance-security-posture/events-reference) that it does not recognize. See [Understand the Activity object](https://platform.claude.com/docs/en/manage-claude/compliance-activity-feed#understand-the-activity-object).
* **Late activities:** An integration that only asks for newer activities misses one that becomes queryable late. Add the [4-hour re-read](https://platform.claude.com/docs/en/manage-claude/compliance-security-posture/send-events#run-it-on-a-schedule) and the [daily 15-day re-read](https://platform.claude.com/docs/en/manage-claude/compliance-security-posture/send-events#re-read-15-days-once-a-day) to the integration.
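
A handler that passes unrecognized values through might look like this minimal sketch. `handle`, `STATUS_LABELS`, the `status_label` field, and the values `future_status` and `future_type` are hypothetical; only `accepted_risk` comes from this page.

```python
# Only one known value is listed here. Extend it from the events reference.
STATUS_LABELS = {"accepted_risk": "Accepted risk"}


def handle(activity: dict) -> dict:
    """Hypothetical handler. It never rejects an unknown type or value."""
    event = dict(activity)  # Copy every field, recognized or not.
    if "status" in activity:
        status = activity["status"]
        # Fall back to the raw value instead of raising or dropping the event.
        event["status_label"] = STATUS_LABELS.get(status, status)
    return event


known = handle({"id": "a1", "status": "accepted_risk"})
new_value = handle({"id": "a2", "status": "future_status"})  # Made-up value.
new_type = handle({"id": "a3", "type": "future_type"})  # Made-up type.
print(known["status_label"], "|", new_value["status_label"])  # Accepted risk | future_status
```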

## Check that it works

After someone attests to a control, run the loop until it stores the new activity. Then run it again and confirm that it does not store that activity a second time.
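
The same check can be automated, as in this sketch. It assumes your loop is a function that takes a set of stored IDs and a `store` callback; `times_stored` and `fake_run` are hypothetical, and `fake_run` stands in for a real run against the API.

```python
def times_stored(run, activity_id):
    """Hypothetical check: run twice, count how often activity_id was stored."""
    stored_ids, events = set(), []
    run(stored_ids, events.append)  # Assumed signature: run(stored_ids, store).
    run(stored_ids, events.append)  # The second window overlaps the first.
    return sum(1 for event in events if event["id"] == activity_id)


def fake_run(stored_ids, store):
    """Stand-in for one run: the window always returns the same made-up activity."""
    for activity in [{"id": "activity_example"}]:
        if activity["id"] not in stored_ids:
            store(activity)
            stored_ids.add(activity["id"])


print(times_stored(fake_run, "activity_example"))  # 1
```

A count of 2 means deduplication is broken, and 0 means neither run returned the activity. Counting one `id` keeps the check stable if other activities arrive between the runs.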

## Next steps

* To alert on the time you stored an activity instead of its `created_at`, see [Detect changes in Security posture](https://platform.claude.com/docs/en/manage-claude/compliance-security-posture/detect-changes#before-you-write-a-rule).
* To map these events to the Open Cybersecurity Schema Framework (OCSF), see [Map Security posture events to OCSF](https://platform.claude.com/docs/en/manage-claude/compliance-security-posture/ocsf-mapping).
* For current results, see [Security posture results reference](https://platform.claude.com/docs/en/manage-claude/compliance-security-posture/results-reference).
